---
title: Create Skill
url: https://platform.claude.com/docs/en/api/skills/create
---

# Create Skill

**POST** `/v1/skills`

Creates a Skill from a set of uploaded files.

## Headers

- `"anthropic-version": optional string`

  The version of the Claude API you want to use.

  For details, see [versioning and version history](https://platform.claude.com/docs/en/api/versioning?sdk=http).

- `"anthropic-workspace-id": optional string`

  Selects the Workspace for this request. The value is a Workspace ID (for example, `wrkspc_011CZkZaBF1tNoB5wlCeusgy`).

  Only needed for credentials that can act on more than one Workspace. A credential that belongs to a specific Workspace may omit it; if sent, it must match that Workspace.
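
A script that runs under both kinds of credential can send the Workspace header conditionally. This is a minimal sketch: `skill_headers` is a hypothetical helper, `ANTHROPIC_WORKSPACE_ID` is an assumed variable name, and the version string is the one used in this page's curl examples.

```bash
# skill_headers (hypothetical helper): print request headers, one per line.
skill_headers() {
  printf 'anthropic-version: %s\n' '2026-10-21'
  # ANTHROPIC_WORKSPACE_ID is an assumed variable name.
  # Emit the Workspace header only when it is set and non-empty.
  if [ -n "${ANTHROPIC_WORKSPACE_ID:-}" ]; then
    printf 'anthropic-workspace-id: %s\n' "$ANTHROPIC_WORKSPACE_ID"
  fi
}

ANTHROPIC_WORKSPACE_ID=wrkspc_011CZkZaBF1tNoB5wlCeusgy
skill_headers
```

curl 7.55.0 and later can read headers from standard input with `-H @-`, so the output can be piped straight into the request.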

## Body parameters (form-data)

- `"files[]": array of file`

  Files to upload for the Skill.

  All files must be in the same top-level directory, and that directory must contain a SKILL.md file at its root.

- `display_name: optional string or null`

  Human-readable, single-line label for the Skill. Maximum 255 characters. Not unique.
  When omitted, it is derived from the SKILL.md frontmatter `name`, so the
  created Skill always has one.
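
The directory and length rules can be checked before uploading. The sketch below turns a local directory into curl form options. By default curl sends only the base name of each file, so it sets `filename=` explicitly to a path that starts with the top-level directory, as in `my-skill/SKILL.md`. `skill_form` and the `my-skill` directory are hypothetical, and paths and labels are assumed to contain no quotes, backslashes, semicolons, commas, or newlines.

```bash
# skill_form DIR [DISPLAY_NAME] (hypothetical helper): print curl config lines.
# Assumes paths and labels have no quotes, backslashes, semicolons, commas, or newlines.
skill_form() {
  dir=${1%/}
  label=${2:-}
  top=$(basename "$dir")
  if [ ! -f "$dir/SKILL.md" ]; then
    echo "missing $dir/SKILL.md" >&2
    return 1
  fi
  if [ "${#label}" -gt 255 ]; then
    echo "display_name exceeds 255 characters" >&2
    return 1
  fi
  # One files[] part per file, named relative to the top-level directory.
  find "$dir" -type f | LC_ALL=C sort | while IFS= read -r path; do
    printf 'form = "files[]=@%s;filename=%s/%s"\n' "$path" "$top" "${path#"$dir"/}"
  done
  # Leave display_name out when no label is given.
  if [ -n "$label" ]; then
    printf 'form-string = "display_name=%s"\n' "$label"
  fi
}

# Build a hypothetical Skill directory and print its form options.
work=$(mktemp -d)
mkdir -p "$work/my-skill/scripts"
printf '%s\n' '---' 'name: my-skill' 'description: Example Skill' '---' > "$work/my-skill/SKILL.md"
printf '%s\n' 'echo hello' > "$work/my-skill/scripts/run.sh"
(cd "$work" && skill_form my-skill 'My Skill')
```

The output is in curl's config file format, so it can be piped into `curl -K -` together with the URL and headers. `form-string` sends the label literally, so a leading `@` or `<` is not treated as a file reference.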

## Returns

- `Skill object`

  - `type: "skill"`

    Object type.

    For Skills, this is always `"skill"`.

    default: skill

  - `id: string`

    Unique identifier for the Skill.

    The format and length of IDs may change over time.

  - `created_at: string`

    ISO 8601 timestamp of when the Skill was created.

    format: date-time

  - `display_name: string`

    Human-readable, single-line label for the Skill. Maximum 255 characters. Not unique.
    Always set: when omitted at creation, it is derived from the SKILL.md
    frontmatter `name`.

  - `latest_version_id: string`

    ID of the newest Skill Version, which is what `latest` references resolve to. Always set: a Skill holds at least one version.

  - `source: SkillSource`

    Where the Skill comes from, given as an object whose `type` field names the source.

    - `type: "custom" or "anthropic" or "anthropic_example" or "plugin"`

      Where the Skill comes from.

      Possible values:

      * `"custom"`: authored by the platform user; private to their workspace
      * `"anthropic"`: published by Anthropic; shared and read-only
      * `"anthropic_example"`: Anthropic-published sample Skill
      * `"plugin"`: resolved from an installed plugin

  - `updated_at: string`

    ISO 8601 timestamp of when the Skill was last updated.

    format: date-time

## Errors

In addition to the codes listed here, this method, like any other, can return the general [HTTP errors](https://platform.claude.com/docs/en/api/errors?sdk=http).

Each code below is the value of `error.details.error_code` in the response body.

- `claude_code_key_creator_not_member` (HTTP status 400)

  The API key belongs to the Claude Code workspace, and the user who created it is no longer a member of the organization or of that workspace.

- `cmek_key_disabled` (HTTP status 400)

  The workspace's customer-managed encryption key is disabled or revoked. Re-enable the key, then retry.

- `cmek_key_network_blocked` (HTTP status 400)

  The key management service's network access controls blocked the request to the workspace's customer-managed encryption key. The key itself may be healthy.

- `organization_on_hold` (HTTP status 400)

  Anthropic has disabled the organization for trust and safety reasons. An organization disabled for any other reason, such as billing, does not get this code. `appeal_url`, when present, is where the organization can appeal.

- `storage_quota_exceeded` (HTTP status 400)

  The organization's file storage quota is exhausted. Delete files to free up space, then retry the upload.

- `cmek_context_unavailable` (HTTP status 503)

  The workspace's encryption settings could not be read, so the request was refused. Retry in a few minutes.
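
The codes above differ in whether a retry can help. One way to group them is sketched below; `error_action` and its output labels are hypothetical, and treating codes without stated retry guidance as `stop` is an assumption.

```bash
# error_action CODE (hypothetical helper): map error.details.error_code to a next step.
# The printed labels are illustrative, not part of the API.
error_action() {
  case $1 in
    # 503: transient, retry in a few minutes.
    cmek_context_unavailable)
      echo retry-later ;;
    # 400: re-enable the key or delete files first, then retry.
    cmek_key_disabled|storage_quota_exceeded)
      echo fix-then-retry ;;
    # 400: no retry guidance is given (assumption: do not retry automatically).
    claude_code_key_creator_not_member|cmek_key_network_blocked|organization_on_hold)
      echo stop ;;
    # Anything else: consult the general HTTP errors.
    *)
      echo general-error ;;
  esac
}

error_action storage_quota_exceeded   # prints "fix-then-retry"
```

Branching on the error code rather than the HTTP status matters here because five of the six codes share status 400 but call for different fixes.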

## Example

```bash
# Repeat the -F option once per file; the set must include SKILL.md.
curl https://api.anthropic.com/v1/skills \
    -H 'Content-Type: multipart/form-data' \
    -H 'anthropic-version: 2026-10-21' \
    -H "Authorization: Bearer $ANTHROPIC_API_KEY" \
    -F 'files[]=@/path/to/file'
```

### Response (200)

```json
{
  "id": "skill_01JAbcdefghijklmnopqrstuvw",
  "created_at": "2024-10-30T23:58:27.427722Z",
  "display_name": "display_name",
  "latest_version_id": "latest_version_id",
  "source": {
    "type": "custom"
  },
  "type": "skill",
  "updated_at": "2024-10-30T23:58:27.427722Z"
}
```
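
A script will usually keep `id` and `latest_version_id` for later requests. The sketch below extracts them without extra tools, using an abridged copy of the sample response. `json_string` is a hypothetical helper that assumes the key occurs once and its value is a string with no escaped quotes.

```bash
# json_string KEY (hypothetical helper): print the string value of KEY from JSON on stdin.
# Assumes KEY occurs once and its value has no escaped quotes.
json_string() {
  sed -n "s/.*\"$1\"[[:space:]]*:[[:space:]]*\"\([^\"]*\)\".*/\1/p"
}

# Abridged sample response.
response='{"id": "skill_01JAbcdefghijklmnopqrstuvw", "latest_version_id": "latest_version_id"}'

# Treat IDs as opaque strings: their format and length may change.
skill_id=$(printf '%s\n' "$response" | json_string id)
version_id=$(printf '%s\n' "$response" | json_string latest_version_id)
echo "$skill_id"   # prints "skill_01JAbcdefghijklmnopqrstuvw"
```

The helper is unsuitable for `type`, which appears both at the top level and inside `source`. A real JSON parser, such as `jq -r .source.type`, is the safer choice for nested fields.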

## Example (Claude Platform on AWS)

```bash
# The endpoint is regional, and the Workspace is selected by header.
curl "https://aws-external-anthropic.$AWS_REGION.api.aws/v1/skills" \
    -H 'Content-Type: multipart/form-data' \
    -H 'anthropic-version: 2026-10-21' \
    -H "Authorization: Bearer $ANTHROPIC_AWS_API_KEY" \
    -H "anthropic-workspace-id: $ANTHROPIC_AWS_WORKSPACE_ID" \
    -F 'files[]=@/path/to/file'
```

## Example (Google Cloud, Anthropic managed)

```bash
# The project and Workspace are part of the URL; gcloud supplies the access token.
curl "https://claude.googleapis.com/v1/projects/$ANTHROPIC_GOOGLE_CLOUD_PROJECT/locations/global/workspaces/$ANTHROPIC_GOOGLE_CLOUD_WORKSPACE_ID/invoke/v1/skills" \
    -H 'Content-Type: multipart/form-data' \
    -H 'anthropic-version: 2026-10-21' \
    -H "Authorization: Bearer $(gcloud auth application-default print-access-token)" \
    -F 'files[]=@/path/to/file'
```

## Example (Microsoft Foundry)

```bash
# Foundry takes the key in an api-key header rather than an Authorization header.
curl "https://$ANTHROPIC_FOUNDRY_RESOURCE.services.ai.azure.com/anthropic/v1/skills" \
    -H 'Content-Type: multipart/form-data' \
    -H 'anthropic-version: 2026-10-21' \
    -H "api-key: $ANTHROPIC_FOUNDRY_API_KEY" \
    -F 'files[]=@/path/to/file'
```
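
The four examples differ only in URL and credential headers, so they can share one wrapper. This is a sketch: `create_skill` and the platform labels are hypothetical, while the URLs, headers, and variable names come from the examples above. It leaves out the explicit `Content-Type` header because curl sets `multipart/form-data` itself when `-F` is used.

```bash
# create_skill PLATFORM [curl options...] (hypothetical helper and platform labels)
create_skill() {
  platform=$1
  shift
  # Prepend the platform's URL and credential headers to the caller's options.
  case $platform in
    claude)
      set -- https://api.anthropic.com/v1/skills \
        -H "Authorization: Bearer $ANTHROPIC_API_KEY" "$@" ;;
    aws)
      set -- "https://aws-external-anthropic.$AWS_REGION.api.aws/v1/skills" \
        -H "Authorization: Bearer $ANTHROPIC_AWS_API_KEY" \
        -H "anthropic-workspace-id: $ANTHROPIC_AWS_WORKSPACE_ID" "$@" ;;
    gcp)
      set -- "https://claude.googleapis.com/v1/projects/$ANTHROPIC_GOOGLE_CLOUD_PROJECT/locations/global/workspaces/$ANTHROPIC_GOOGLE_CLOUD_WORKSPACE_ID/invoke/v1/skills" \
        -H "Authorization: Bearer $(gcloud auth application-default print-access-token)" "$@" ;;
    foundry)
      set -- "https://$ANTHROPIC_FOUNDRY_RESOURCE.services.ai.azure.com/anthropic/v1/skills" \
        -H "api-key: $ANTHROPIC_FOUNDRY_API_KEY" "$@" ;;
    *)
      echo "unknown platform: $platform" >&2
      return 1 ;;
  esac
  # The version header is the same on every platform.
  curl -H 'anthropic-version: 2026-10-21' "$@"
}
```

For example, `create_skill foundry -F 'files[]=@/path/to/file'` sends the Microsoft Foundry request.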