---
title: Create Skill Version
url: https://platform.claude.com/docs/en/api/skills/versions/create
---

# Create Skill Version

**POST** `/v1/skills/{skill_id}/versions`

Create a new version of an existing skill by uploading its files.

## Path parameters

- `skill_id: string`

  Unique identifier for the skill.

  The format and length of IDs may change over time.

## Headers

- `"anthropic-version": optional string`

  The version of the Claude API you want to use.

  Read more about [versioning and our version history](https://platform.claude.com/docs/en/api/versioning?sdk=http).

- `"anthropic-workspace-id": optional string`

  Optional header to select the Workspace for this request. The value is a Workspace ID (for example, `wrkspc_011CZkZaBF1tNoB5wlCeusgy`).

  Only needed for credentials that can act on more than one Workspace. A credential that belongs to a specific Workspace may omit it; if sent, it must match that Workspace.
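
Because `anthropic-workspace-id` is needed only for some credentials, a client script may want to send it conditionally. The following is a minimal sketch, assuming a hypothetical helper named `skill_headers` that takes an optional Workspace ID. The version string is the one used in the examples on this page.

```bash
# Hypothetical helper (not part of the API): print request headers, one per line.
# $1 is an optional Workspace ID.
skill_headers() {
  printf '%s\n' 'anthropic-version: 2026-10-21'
  # Add the workspace header only when an ID was supplied.
  if [ -n "${1:-}" ]; then
    printf 'anthropic-workspace-id: %s\n' "$1"
  fi
}

# Credential that can act on several Workspaces: select one explicitly.
skill_headers wrkspc_011CZkZaBF1tNoB5wlCeusgy

# Credential that belongs to one Workspace: omit the header.
skill_headers
```

Each printed line can be passed to `curl` with its own `-H` option.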

## Body parameters (form-data)

- `"files[]": array of file`

  Files to upload for the skill.

  All files must be in the same top-level directory, and the upload must include a `SKILL.md` file at the root of that directory.
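
The layout rule can be checked locally before uploading. The sketch below builds one `files[]` form field per file and uses curl's `;filename=` modifier to keep the top-level directory in each uploaded name. It assumes the API reads the directory structure from those multipart filenames and that paths contain no characters curl treats specially in `-F` values (such as `;` or `,`). The directory `my-skill` and the helper `skill_form_fields` are hypothetical.

```bash
# Hypothetical sample skill: SKILL.md at the root plus one nested file.
workdir=$(mktemp -d)
mkdir -p "$workdir/my-skill/scripts"
printf '%s\n' '---' 'name: my-skill' 'description: Example skill.' '---' \
  > "$workdir/my-skill/SKILL.md"
echo 'echo hello' > "$workdir/my-skill/scripts/run.sh"

# Hypothetical helper: print one curl -F value per file under directory $1.
skill_form_fields() {
  dir=${1%/}
  # Fail early if SKILL.md is not at the root of the directory.
  if [ ! -f "$dir/SKILL.md" ]; then
    echo "missing $dir/SKILL.md" >&2
    return 1
  fi
  top=$(basename "$dir")
  find "$dir" -type f | LC_ALL=C sort | while IFS= read -r f; do
    # Assumption: the uploaded filename carries the path <top>/<relative path>.
    printf 'files[]=@%s;filename=%s/%s\n' "$f" "$top" "${f#"$dir"/}"
  done
}

skill_form_fields "$workdir/my-skill"
```

Each printed line can be passed to `curl` with its own `-F` option, so every file shares the same top-level directory.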

## Returns

- `SkillVersion object`

  - `type: "skill_version"`

    Object type.

    For Skill Versions, this is always `"skill_version"`.

    default: skill_version

  - `id: string`

    Unique identifier for this Skill Version. Use this ID to address the version
    in paths and to pin it in references.

  - `created_at: string`

    ISO 8601 timestamp of when the skill was created.

    format: date-time

  - `description: string`

    Description of the skill version.

    This is extracted from the `SKILL.md` file in the skill upload.

  - `name: string`

    The Skill's immutable kebab-case slug, set at creation from the `name` field
    in the first upload's `SKILL.md` frontmatter (or from its enclosing
    directory). Every later upload must resolve to the same value. This value is
    also the top-level directory of the Skill's mounted files and the base name
    of a downloaded archive.

  - `skill_id: string`

    Unique identifier for the skill.

    The format and length of IDs may change over time.
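
Since every later upload must resolve to the same `name`, a local check can catch a mismatch before the request is sent. The following reads the `name` from the SKILL.md frontmatter, and handles a value that is a single unquoted line. The helper `resolve_skill_name`, the variable `expected_name`, and the sample directories are hypothetical.

```bash
# Hypothetical helper: print the frontmatter `name` from the SKILL.md in directory $1.
resolve_skill_name() {
  dir=${1%/}
  # Read `name:` only from the frontmatter block delimited by `---` lines.
  name=$(awk 'NR == 1 && $0 != "---" { exit }
              NR > 1 && $0 == "---" { exit }
              NR > 1 && sub(/^name:[ \t]*/, "") { print; exit }' "$dir/SKILL.md")
  printf '%s\n' "$name"
}

# Hypothetical samples: one with the expected name, one with a different name.
root=$(mktemp -d)
mkdir -p "$root/my-skill" "$root/other-skill"
printf '%s\n' '---' 'name: my-skill' '---' > "$root/my-skill/SKILL.md"
printf '%s\n' '---' 'name: other-skill' '---' > "$root/other-skill/SKILL.md"

# Compare against the `name` returned for an earlier version.
expected_name=my-skill
for d in "$root/my-skill" "$root/other-skill"; do
  if [ "$(resolve_skill_name "$d")" = "$expected_name" ]; then
    echo "ok: $(basename "$d")"
  else
    echo "name mismatch: $(basename "$d")" >&2
  fi
done
```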

## Errors

Any method can also return the general [HTTP errors](https://platform.claude.com/docs/en/api/errors?sdk=http).

Each code below is the value of `error.details.error_code` in the response body.

- `claude_code_key_creator_not_member` (HTTP status 400)

  The API key belongs to the Claude Code workspace, and the user who created it is no longer a member of the organization or of that workspace.

- `cmek_key_disabled` (HTTP status 400)

  The workspace's customer-managed encryption key is disabled or revoked. Re-enable the key, then retry.

- `cmek_key_network_blocked` (HTTP status 400)

  The key management service's network access controls blocked the request to the workspace's customer-managed encryption key. The key itself may be healthy.

- `organization_on_hold` (HTTP status 400)

  Anthropic has disabled the organization for trust and safety reasons. An organization disabled for any other reason, such as billing, does not get this code. `appeal_url`, when present, is where the organization can appeal.

- `storage_quota_exceeded` (HTTP status 400)

  The organization's file storage quota is exhausted. Delete files to free up space, then retry the upload.

- `cmek_context_unavailable` (HTTP status 503)

  The workspace's encryption settings could not be read, so the request was refused. Retry in a few minutes.
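
These codes call for different responses, so a client may branch on `error.details.error_code`. The sketch below is one possible grouping based on the descriptions above. The helper `next_step`, its output labels, and the trimmed sample body are hypothetical, and the `sed` extraction assumes `error_code` appears once in the body; a JSON parser is more robust.

```bash
# Hypothetical helper: map an error response body ($1) to a suggested action.
next_step() {
  # Assumption: "error_code" occurs once, as a plain string value.
  code=$(printf '%s\n' "$1" | sed -n 's/.*"error_code" *: *"\([^"]*\)".*/\1/p')
  case $code in
    # 503: retry in a few minutes.
    cmek_context_unavailable) echo retry-later ;;
    # Re-enable the key or free up storage, then retry.
    cmek_key_disabled | storage_quota_exceeded) echo fix-then-retry ;;
    # Assumption: these need a person to review membership, network, or account state.
    claude_code_key_creator_not_member | cmek_key_network_blocked | organization_on_hold)
      echo escalate ;;
    # Anything else, including the general HTTP errors.
    *) echo unhandled ;;
  esac
}

# Hypothetical body trimmed to the documented error.details.error_code path.
next_step '{"error": {"details": {"error_code": "storage_quota_exceeded"}}}'
```

Only `cmek_context_unavailable` is treated as retryable without any change, since its description is the only one that asks for nothing more than waiting.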

## Example

```bash
# Requires SKILL_ID and ANTHROPIC_API_KEY to be set.
curl "https://api.anthropic.com/v1/skills/$SKILL_ID/versions" \
    -H 'Content-Type: multipart/form-data' \
    -H 'anthropic-version: 2026-10-21' \
    -H "Authorization: Bearer $ANTHROPIC_API_KEY" \
    -F 'files[]=@/path/to/file'
```

### Response (200)

```json
{
  "id": "id",
  "created_at": "2024-10-30T23:58:27.427722Z",
  "description": "description",
  "name": "name",
  "skill_id": "skill_01JAbcdefghijklmnopqrstuvw",
  "type": "skill_version"
}
```
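
To pin the new version later, a script needs the `id` from this response. A minimal sketch follows, using a shortened copy of the sample body in place of live `curl` output. The helper `json_string_field` is hypothetical and assumes a flat object whose string values contain no escaped quotes; a JSON parser is the safer choice for production scripts.

```bash
# Shortened sample body; in practice this would be the output of the curl call.
response='{
  "id": "id",
  "skill_id": "skill_01JAbcdefghijklmnopqrstuvw",
  "type": "skill_version"
}'

# Hypothetical helper: print the string value of key $2 from JSON text $1.
# Assumption: flat object, no escaped quotes inside values.
json_string_field() {
  printf '%s\n' "$1" | sed -n "s/.*\"$2\" *: *\"\([^\"]*\)\".*/\1/p"
}

# The quoted key match keeps "id" distinct from "skill_id".
version_id=$(json_string_field "$response" id)
skill_id=$(json_string_field "$response" skill_id)
echo "created version $version_id of $skill_id"
```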

## Example (Claude Platform on AWS)

```bash
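# Requires AWS_REGION, SKILL_ID, ANTHROPIC_AWS_API_KEY, and ANTHROPIC_AWS_WORKSPACE_ID to be set.
curl "https://aws-external-anthropic.$AWS_REGION.api.aws/v1/skills/$SKILL_ID/versions" \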
    -H 'Content-Type: multipart/form-data' \
    -H 'anthropic-version: 2026-10-21' \
    -H "Authorization: Bearer $ANTHROPIC_AWS_API_KEY" \
    -H "anthropic-workspace-id: $ANTHROPIC_AWS_WORKSPACE_ID" \
    -F 'files[]=@/path/to/file'
```

## Example (Google Cloud, Anthropic managed)

```bash
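# Requires ANTHROPIC_GOOGLE_CLOUD_PROJECT, ANTHROPIC_GOOGLE_CLOUD_WORKSPACE_ID, and SKILL_ID
# to be set; the bearer token comes from gcloud application default credentials.
curl "https://claude.googleapis.com/v1/projects/$ANTHROPIC_GOOGLE_CLOUD_PROJECT/locations/global/workspaces/$ANTHROPIC_GOOGLE_CLOUD_WORKSPACE_ID/invoke/v1/skills/$SKILL_ID/versions" \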
    -H 'Content-Type: multipart/form-data' \
    -H 'anthropic-version: 2026-10-21' \
    -H "Authorization: Bearer $(gcloud auth application-default print-access-token)" \
    -F 'files[]=@/path/to/file'
```

## Example (Microsoft Foundry)

```bash
# Requires ANTHROPIC_FOUNDRY_RESOURCE, SKILL_ID, and ANTHROPIC_FOUNDRY_API_KEY to be set.
curl "https://$ANTHROPIC_FOUNDRY_RESOURCE.services.ai.azure.com/anthropic/v1/skills/$SKILL_ID/versions" \
    -H 'Content-Type: multipart/form-data' \
    -H 'anthropic-version: 2026-10-21' \
    -H "api-key: $ANTHROPIC_FOUNDRY_API_KEY" \
    -F 'files[]=@/path/to/file'
```