---
title: Delete Skill
url: https://platform.claude.com/docs/en/api/skills/delete
---

# Delete Skill

**DELETE** `/v1/skills/{skill_id}`

Deletes the Skill identified by `skill_id`.

## Path parameters

- `skill_id: string`

  Unique identifier for the Skill.

  The format and length of IDs may change over time.
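
Because the ID format may change, clients are safer treating `skill_id` as an opaque string. A minimal sketch of building the request URL that way, where `skill_url` is a hypothetical helper:

```bash
# Hypothetical helper: print the request URL for a Skill ID.
skill_url() {
  # Reject only an empty ID; do not check for a prefix or a fixed length.
  if [ -z "${1:-}" ]; then
    echo "skill_id is required" >&2
    return 1
  fi
  printf 'https://api.anthropic.com/v1/skills/%s\n' "$1"
}
```

The empty check stops an unset variable from producing a request to `/v1/skills/` with no ID.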

## Headers

- `"anthropic-version": optional string`

  The version of the Claude API you want to use.

  See [versioning and version history](https://platform.claude.com/docs/en/api/versioning?sdk=http) for details.

- `"anthropic-workspace-id": optional string`

  Selects the Workspace for this request. The value is a Workspace ID (for example, `wrkspc_011CZkZaBF1tNoB5wlCeusgy`).

  Only needed for credentials that can act on more than one Workspace. A credential that belongs to a specific Workspace may omit it; if sent, it must match that Workspace.
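
One way to follow this rule in a script is to send `anthropic-workspace-id` only when a Workspace ID is supplied. A minimal sketch, where `request_headers` is a hypothetical helper and the version string is the one used in this page's examples:

```bash
# Hypothetical helper: print the request headers, one per line.
request_headers() {
  echo 'anthropic-version: 2026-10-21'
  # Add the Workspace header only when a non-empty ID is passed in.
  if [ -n "${1:-}" ]; then
    printf 'anthropic-workspace-id: %s\n' "$1"
  fi
}
```

With curl 7.55.0 or later, the output can be piped into `curl -H @-`, which reads one header per line from standard input. Authentication headers still have to be added separately.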

## Returns

- `DeletedSkill object`

  - `type: "skill_deleted"`

    Deleted object type.

    For Skills, this is always `"skill_deleted"`.

    Default: `"skill_deleted"`

  - `skill_id: string`

    ID of the deleted Skill.

  - `id: string`

    **Deprecated**: Use `skill_id` instead; `id` always has the same value.

    Unique identifier for the Skill.

    The format and length of IDs may change over time.
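
A client can confirm the deletion by checking `type` and then reading `skill_id` rather than the deprecated `id`. A minimal sketch, where `json_string` and `deleted_skill_id` are hypothetical helpers and `sed` stands in for a real JSON parser, assuming each key sits on the same line as its value and values contain no escaped quotes:

```bash
# Hypothetical helper: print the string value of key $1 from JSON on stdin.
# Assumption: key and value share a line, and values have no escaped quotes.
json_string() {
  sed -n "s/.*\"$1\"[[:space:]]*:[[:space:]]*\"\([^\"]*\)\".*/\1/p"
}

# Hypothetical helper: print the deleted Skill's ID, or fail for other bodies.
deleted_skill_id() {
  body=$(cat)
  object_type=$(printf '%s\n' "$body" | json_string type)
  [ "$object_type" = "skill_deleted" ] || return 1
  # Read skill_id; the id field is deprecated.
  printf '%s\n' "$body" | json_string skill_id
}
```

For anything beyond a quick script, a JSON-aware tool such as `jq` is the more robust choice.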

## Errors

Like any method, this one can return the general [HTTP errors](https://platform.claude.com/docs/en/api/errors?sdk=http) in addition to the codes listed here.

Each code below appears as the value of `error.details.error_code` in the response body.

- `claude_code_key_creator_not_member` (HTTP status 400)

  The API key belongs to the Claude Code workspace, and the user who created it is no longer a member of the organization or of that workspace.

- `organization_on_hold` (HTTP status 400)

  Anthropic has disabled the organization for trust and safety reasons. An organization disabled for any other reason, such as billing, does not get this code. `appeal_url`, when present, is where the organization can appeal.
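
Both codes share HTTP status 400, so a client has to branch on `error_code` to tell them apart. A minimal sketch, where `describe_error` and its messages are hypothetical, `sed` stands in for a real JSON parser, and `appeal_url` is matched wherever it appears in the body:

```bash
# Hypothetical helper: read an error body on stdin and print a short summary.
# Assumption: key and value share a line, and values have no escaped quotes.
describe_error() {
  body=$(cat)
  code=$(printf '%s\n' "$body" |
    sed -n 's/.*"error_code"[[:space:]]*:[[:space:]]*"\([^"]*\)".*/\1/p')
  case "$code" in
    claude_code_key_creator_not_member)
      echo "key creator is no longer a member"
      ;;
    organization_on_hold)
      # appeal_url is optional, so mention it only when present.
      url=$(printf '%s\n' "$body" |
        sed -n 's/.*"appeal_url"[[:space:]]*:[[:space:]]*"\([^"]*\)".*/\1/p')
      echo "organization on hold${url:+, appeal at $url}"
      ;;
    *)
      # No listed code: treat it as a general HTTP error.
      echo "general error"
      ;;
  esac
}
```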

## Example

```bash
# Set SKILL_ID and ANTHROPIC_API_KEY before running.
curl "https://api.anthropic.com/v1/skills/$SKILL_ID" \
    -X DELETE \
    -H 'anthropic-version: 2026-10-21' \
    -H "Authorization: Bearer $ANTHROPIC_API_KEY"
```

### Response (200)

```json
{
  "id": "skill_01JAbcdefghijklmnopqrstuvw",
  "skill_id": "skill_01JAbcdefghijklmnopqrstuvw",
  "type": "skill_deleted"
}
```
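
By default, curl exits successfully even when the server returns an error status, so a script needs its own check. A minimal sketch that wraps the same request, where `delete_skill` is a hypothetical helper and any status other than 200 is assumed to be a failure:

```bash
# Hypothetical helper: delete a Skill and fail unless the status is 200.
delete_skill() {
  # -w appends the HTTP status code on its own line after the body.
  response=$(curl -sS -w '\n%{http_code}' \
    "https://api.anthropic.com/v1/skills/$1" \
    -X DELETE \
    -H 'anthropic-version: 2026-10-21' \
    -H "Authorization: Bearer $ANTHROPIC_API_KEY") || return 1

  # Split the output into the status (last line) and the body (the rest).
  http_status=$(printf '%s\n' "$response" | tail -n 1)
  body=$(printf '%s\n' "$response" | sed '$d')

  # Assumption: only 200 counts as success.
  if [ "$http_status" != "200" ]; then
    printf 'HTTP %s: %s\n' "$http_status" "$body" >&2
    return 1
  fi
  printf '%s\n' "$body"
}
```

Calling `delete_skill "$SKILL_ID"` prints the response body on success and writes the error body to standard error otherwise.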

## Example (Claude Platform on AWS)

```bash
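# Signs the request with AWS SigV4 (--aws-sigv4 requires curl 7.75.0 or later).
# x-amz-security-token carries the session token for temporary AWS credentials.
curl "https://aws-external-anthropic.$AWS_REGION.api.aws/v1/skills/$SKILL_ID" \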
    -X DELETE \
    -H 'anthropic-version: 2026-10-21' \
    --aws-sigv4 "aws:amz:$AWS_REGION:aws-external-anthropic" \
    --user "$AWS_ACCESS_KEY_ID:$AWS_SECRET_ACCESS_KEY" \
    -H "x-amz-security-token: $AWS_SESSION_TOKEN" \
    -H "anthropic-workspace-id: $ANTHROPIC_AWS_WORKSPACE_ID"
```

## Example (Google Cloud, Anthropic managed)

```bash
# Authenticates with an access token from Application Default Credentials.
curl "https://claude.googleapis.com/v1/projects/$ANTHROPIC_GOOGLE_CLOUD_PROJECT/locations/global/workspaces/$ANTHROPIC_GOOGLE_CLOUD_WORKSPACE_ID/invoke/v1/skills/$SKILL_ID" \
    -X DELETE \
    -H 'anthropic-version: 2026-10-21' \
    -H "Authorization: Bearer $(gcloud auth application-default print-access-token)"
```

## Example (Microsoft Foundry)

```bash
# Authenticates with the Foundry API key in the api-key header.
curl "https://$ANTHROPIC_FOUNDRY_RESOURCE.services.ai.azure.com/anthropic/v1/skills/$SKILL_ID" \
    -X DELETE \
    -H 'anthropic-version: 2026-10-21' \
    -H "api-key: $ANTHROPIC_FOUNDRY_API_KEY"
```