---
title: Delete Skill Version
url: https://platform.claude.com/docs/en/api/skills/versions/delete
---

# Delete Skill Version

**DELETE** `/v1/skills/{skill_id}/versions/{version}`

Deletes a single version of a skill.

## Path parameters

- `skill_id: string`

  Unique identifier for the skill.

  The format and length of IDs may change over time.

- `version: string`

  Identifies the skill version by its version ID.

  Requests that carry the `skills-2025-10-02` beta header identify the version by its Unix epoch timestamp instead (for example, `1759178010641129`).
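
A minimal sketch of a delete that addresses the version by timestamp. It assumes the beta value is sent in an `anthropic-beta` header (this page does not name the header) and that it can be combined with the `anthropic-version` value used in this page's examples. The function name `delete_by_timestamp` is hypothetical.

```bash
# Hypothetical helper. Usage: delete_by_timestamp SKILL_ID TIMESTAMP
# Assumption: the beta value travels in the `anthropic-beta` header.
delete_by_timestamp() {
  curl "https://api.anthropic.com/v1/skills/$1/versions/$2" \
      -X DELETE \
      -H 'anthropic-version: 2026-10-21' \
      -H 'anthropic-beta: skills-2025-10-02' \
      -H "Authorization: Bearer $ANTHROPIC_API_KEY"
}

# Example call:
#   delete_by_timestamp "$SKILL_ID" 1759178010641129
```

Without the beta header, the last path segment is read as a version ID, so the header and the identifier format need to change together.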

## Headers

- `"anthropic-version": optional string`

  The version of the Claude API you want to use.

  Read more about [versioning and the version history](https://platform.claude.com/docs/en/api/versioning?sdk=http).

- `"anthropic-workspace-id": optional string`

  Selects the Workspace for this request. The value is a Workspace ID (for example, `wrkspc_011CZkZaBF1tNoB5wlCeusgy`).

  Only needed for credentials that can act on more than one Workspace. A credential that belongs to a specific Workspace may omit it; if sent, it must match that Workspace.
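
One way to handle the optional Workspace header is to send it only when a Workspace ID is configured. This is a sketch: the function name `delete_skill_version` and the variable `ANTHROPIC_WORKSPACE_ID` are hypothetical names chosen for illustration.

```bash
# Hypothetical helper. Usage: delete_skill_version SKILL_ID VERSION
delete_skill_version() {
  url="https://api.anthropic.com/v1/skills/$1/versions/$2"

  # Reuse the positional parameters as the curl argument list.
  set -- -X DELETE \
      -H 'anthropic-version: 2026-10-21' \
      -H "Authorization: Bearer $ANTHROPIC_API_KEY"

  # Assumption: ANTHROPIC_WORKSPACE_ID (hypothetical) is set only for
  # credentials that can act on more than one Workspace.
  if [ -n "${ANTHROPIC_WORKSPACE_ID:-}" ]; then
    set -- "$@" -H "anthropic-workspace-id: $ANTHROPIC_WORKSPACE_ID"
  fi

  curl "$url" "$@"
}

# Example call:
#   delete_skill_version "$SKILL_ID" "$VERSION"
```

Leaving the variable unset for a single-Workspace credential avoids sending a value that might not match that Workspace.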

## Returns

- `DeletedSkillVersion object`

  - `type: "skill_version_deleted"`

    Deleted object type.

    For Skill Versions, this is always `"skill_version_deleted"`.

    default: `skill_version_deleted`

  - `skill_version_id: string`

    ID of the deleted Skill Version.

  - `id: string`

    **Deprecated**: Use `skill_version_id` instead; `id` always has the same value.

    Unique identifier for this Skill Version. This ID addresses the version in request paths and pins it in references.
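
A minimal sketch of consuming this object: confirm `type`, then read `skill_version_id` rather than the deprecated `id`. The helpers `json_string` and `deleted_version_id` are hypothetical, and the `sed` extraction assumes string values without escaped quotes; a real JSON parser is the more robust choice.

```bash
# Hypothetical helper: print the string value of field $1 from JSON on stdin.
# Assumption: the value contains no escaped quotes.
json_string() {
  sed -n "s/.*\"$1\"[[:space:]]*:[[:space:]]*\"\([^\"]*\)\".*/\1/p"
}

# Hypothetical helper: print the deleted version's ID, or return 1 if the
# body on stdin is not a skill_version_deleted object.
deleted_version_id() {
  body=$(cat)
  [ "$(printf '%s\n' "$body" | json_string type)" = skill_version_deleted ] || return 1
  printf '%s\n' "$body" | json_string skill_version_id
}

# Uses the placeholder values from the 200 response; prints skill_version_id
printf '%s\n' '{"id": "id", "skill_version_id": "skill_version_id", "type": "skill_version_deleted"}' \
    | deleted_version_id
```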

## Errors

Like any method, this one can return the general [HTTP errors](https://platform.claude.com/docs/en/api/errors?sdk=http) in addition to the codes listed here.

Each code below is the value of `error.details.error_code` in the response body.

- `claude_code_key_creator_not_member` (HTTP status 400)

  The API key belongs to the Claude Code workspace, and the user who created it is no longer a member of the organization or of that workspace.

- `organization_on_hold` (HTTP status 400)

  Anthropic has disabled the organization for trust and safety reasons. An organization disabled for any other reason, such as billing, does not get this code. `appeal_url`, when present, is where the organization can appeal.
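
Both codes share HTTP status 400, so a caller has to branch on `error_code` to tell them apart. A minimal sketch, assuming `error_code` and `appeal_url` each appear at most once in the body as plain strings; the function `explain_error`, its messages, and the trimmed sample body are hypothetical.

```bash
# Hypothetical helper: read an error body on stdin and print a short summary.
# Assumption: error_code and appeal_url each appear at most once, unescaped.
explain_error() {
  body=$(cat)
  code=$(printf '%s\n' "$body" | sed -n 's/.*"error_code"[[:space:]]*:[[:space:]]*"\([^"]*\)".*/\1/p')
  appeal=$(printf '%s\n' "$body" | sed -n 's/.*"appeal_url"[[:space:]]*:[[:space:]]*"\([^"]*\)".*/\1/p')

  case $code in
    claude_code_key_creator_not_member)
      echo "key creator is no longer a member" ;;
    organization_on_hold)
      # appeal_url is optional, so mention it only when present.
      echo "organization on hold${appeal:+, appeal at $appeal}" ;;
    *)
      # No code listed on this page: treat it as a general HTTP error.
      echo "general HTTP error" ;;
  esac
}

# Hypothetical trimmed body; prints "organization on hold"
printf '%s\n' '{"error": {"details": {"error_code": "organization_on_hold"}}}' | explain_error
```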

## Example

```bash
# Requires SKILL_ID, VERSION, and ANTHROPIC_API_KEY to be set.
curl "https://api.anthropic.com/v1/skills/$SKILL_ID/versions/$VERSION" \
    -X DELETE \
    -H 'anthropic-version: 2026-10-21' \
    -H "Authorization: Bearer $ANTHROPIC_API_KEY"
```

### Response (200)

```json
{
  "id": "id",
  "skill_version_id": "skill_version_id",
  "type": "skill_version_deleted"
}
```

## Example (Claude Platform on AWS)

```bash
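# Signs the request with AWS SigV4 (--aws-sigv4 needs curl 7.75.0 or later).
# The x-amz-security-token header applies to temporary AWS credentials.
curl "https://aws-external-anthropic.$AWS_REGION.api.aws/v1/skills/$SKILL_ID/versions/$VERSION" \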
    -X DELETE \
    -H 'anthropic-version: 2026-10-21' \
    --aws-sigv4 "aws:amz:$AWS_REGION:aws-external-anthropic" \
    --user "$AWS_ACCESS_KEY_ID:$AWS_SECRET_ACCESS_KEY" \
    -H "x-amz-security-token: $AWS_SESSION_TOKEN" \
    -H "anthropic-workspace-id: $ANTHROPIC_AWS_WORKSPACE_ID"
```

## Example (Google Cloud, Anthropic managed)

```bash
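# Authenticates with an access token from Application Default Credentials.
# The project and Workspace are selected through the URL path.
curl "https://claude.googleapis.com/v1/projects/$ANTHROPIC_GOOGLE_CLOUD_PROJECT/locations/global/workspaces/$ANTHROPIC_GOOGLE_CLOUD_WORKSPACE_ID/invoke/v1/skills/$SKILL_ID/versions/$VERSION" \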
    -X DELETE \
    -H 'anthropic-version: 2026-10-21' \
    -H "Authorization: Bearer $(gcloud auth application-default print-access-token)"
```

## Example (Microsoft Foundry)

```bash
# Authenticates with the Foundry API key, sent in the api-key header.
curl "https://$ANTHROPIC_FOUNDRY_RESOURCE.services.ai.azure.com/anthropic/v1/skills/$SKILL_ID/versions/$VERSION" \
    -X DELETE \
    -H 'anthropic-version: 2026-10-21' \
    -H "api-key: $ANTHROPIC_FOUNDRY_API_KEY"
```