---
title: Get Skill
url: https://platform.claude.com/docs/en/api/skills/retrieve
---

# Get Skill

**GET** `/v1/skills/{skill_id}`

Retrieve a single Skill by its ID.

## Path parameters

- `skill_id: string`

  Unique identifier for the Skill.

  The format and length of IDs may change over time.
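
Because the ID format may change, one cautious approach is to treat `skill_id` as an opaque string. This minimal sketch builds the request URL without checking a prefix or length. The `skill_url` helper is hypothetical, and percent-encoding is a defensive assumption rather than a documented requirement.

```bash
#!/usr/bin/env bash

# Hypothetical helper: print the request URL for a given skill_id.
skill_url() {
  # The C locale makes the loop below walk the ID byte by byte.
  local LC_ALL=C
  local id="$1" encoded="" char code hex i

  # Reject only the empty string; never validate prefix or length.
  if [[ -z "$id" ]]; then
    echo "skill_id must not be empty" >&2
    return 1
  fi

  # Assumption: percent-encode anything outside the URL-unreserved set.
  for ((i = 0; i < ${#id}; i++)); do
    char="${id:i:1}"
    case "$char" in
      [A-Za-z0-9._~-]) encoded+="$char" ;;
      *)
        printf -v code '%d' "'$char"
        printf -v hex '%%%02X' "$((code & 255))"
        encoded+="$hex"
        ;;
    esac
  done

  printf 'https://api.anthropic.com/v1/skills/%s\n' "$encoded"
}

skill_url "skill_01JAbcdefghijklmnopqrstuvw"
# https://api.anthropic.com/v1/skills/skill_01JAbcdefghijklmnopqrstuvw
```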

## Headers

- `"anthropic-version": optional string`

  The version of the Claude API you want to use.

  See [API versioning](https://platform.claude.com/docs/en/api/versioning?sdk=http) for details and the version history.

- `"anthropic-workspace-id": optional string`

  Selects the Workspace for this request. The value is a Workspace ID (for example, `wrkspc_011CZkZaBF1tNoB5wlCeusgy`).

  Only needed for credentials that can act on more than one Workspace. A credential that belongs to a specific Workspace may omit it; if sent, it must match that Workspace.
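
The Workspace rule above can be sketched as a request that sends `anthropic-workspace-id` only when a Workspace ID is configured. The `get_skill` function and the `ANTHROPIC_WORKSPACE_ID` variable are hypothetical names chosen for illustration; the URL, version, and authorization header match the first curl example on this page.

```bash
#!/usr/bin/env bash

# Hypothetical helper: fetch a Skill, selecting a Workspace only when one is set.
get_skill() {
  local skill_id="$1"
  local headers=(
    -H 'anthropic-version: 2026-10-21'
    -H "Authorization: Bearer $ANTHROPIC_API_KEY"
  )

  # ANTHROPIC_WORKSPACE_ID is an assumed variable name.
  # Skip the header when the variable is unset or empty.
  if [[ -n "${ANTHROPIC_WORKSPACE_ID:-}" ]]; then
    headers+=(-H "anthropic-workspace-id: $ANTHROPIC_WORKSPACE_ID")
  fi

  curl -sS "https://api.anthropic.com/v1/skills/$skill_id" "${headers[@]}"
}

# Usage with a credential that can act on more than one Workspace:
#   ANTHROPIC_WORKSPACE_ID=wrkspc_011CZkZaBF1tNoB5wlCeusgy get_skill "$SKILL_ID"
```

Leaving the variable unset for a Workspace-scoped credential avoids sending a value that does not match its Workspace.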

## Returns

- `Skill object`

  - `type: "skill"`

    Object type.

    For Skills, this is always `"skill"`.

    default: skill

  - `id: string`

    Unique identifier for the Skill.

    The format and length of IDs may change over time.

  - `created_at: string`

    ISO 8601 timestamp of when the Skill was created.

    format: date-time

  - `display_name: string`

    Human-readable, single-line label for the Skill. Maximum 255 characters. Always set: if omitted at creation, it is derived from the `name` field in the SKILL.md frontmatter. Not unique.

  - `latest_version_id: string`

    ID of the newest Skill Version, which is the version that `latest` references resolve to. Always set: a Skill holds at least one version.

  - `source: SkillSource`

    Object describing where the Skill comes from, identified by its `type` field.

    - `type: "custom" or "anthropic" or "anthropic_example" or "plugin"`

      Where the Skill comes from.

      Possible values:

      * `"custom"`: authored by the platform user; private to their workspace
      * `"anthropic"`: published by Anthropic; shared and read-only
      * `"anthropic_example"`: Anthropic-published sample Skill
      * `"plugin"`: resolved from an installed plugin

  - `updated_at: string`

    ISO 8601 timestamp of when the Skill was last updated.

    format: date-time
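
A minimal sketch of reading the Skill object, assuming `jq` is installed. It shows that the origin lives in the nested `source.type` field, not the top-level `type`. The `describe_source` and `summarize_skill` helpers are hypothetical, and the fallback branch for unlisted values is a defensive assumption.

```bash
#!/usr/bin/env bash

# Hypothetical helper: map a source.type value to its documented meaning.
describe_source() {
  case "$1" in
    custom)            echo "authored by the platform user; private to their workspace" ;;
    anthropic)         echo "published by Anthropic; shared and read-only" ;;
    anthropic_example) echo "Anthropic-published sample Skill" ;;
    plugin)            echo "resolved from an installed plugin" ;;
    # Assumption: tolerate values that are not listed on this page.
    *)                 echo "unrecognized source type: $1" ;;
  esac
}

# Hypothetical helper: read a Skill object on stdin and print a summary (needs jq).
summarize_skill() {
  local json
  json="$(cat)"
  # display_name is not unique, so print the id alongside it.
  echo "name:    $(jq -r '.display_name' <<<"$json") ($(jq -r '.id' <<<"$json"))"
  echo "version: $(jq -r '.latest_version_id' <<<"$json")"
  echo "source:  $(describe_source "$(jq -r '.source.type' <<<"$json")")"
}

# Usage with a saved response body (hypothetical file name):
#   summarize_skill < skill.json
```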

## Errors

In addition to the codes below, any method can return the general [HTTP errors](https://platform.claude.com/docs/en/api/errors?sdk=http).

Each code below is the value of `error.details.error_code` in the response body.

- `claude_code_key_creator_not_member` (HTTP status 400)

  The API key belongs to the Claude Code workspace, and the user who created it is no longer a member of the organization or of that workspace.

- `organization_on_hold` (HTTP status 400)

  Anthropic has disabled the organization for trust and safety reasons. An organization disabled for any other reason, such as billing, does not receive this code. When present, `appeal_url` is the URL where the organization can appeal.
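
Both codes share HTTP status 400, so a client has to read `error.details.error_code` to tell them apart. This is one possible sketch, assuming `jq` is installed. The `explain_error_code` and `fetch_skill` helpers are hypothetical.

```bash
#!/usr/bin/env bash

# Hypothetical helper: turn an error_code value into a short explanation.
explain_error_code() {
  case "$1" in
    claude_code_key_creator_not_member)
      echo "the key's creator is no longer a member of the organization or workspace" ;;
    organization_on_hold)
      echo "the organization is disabled for trust and safety reasons" ;;
    *)
      echo "see the general HTTP errors" ;;
  esac
}

# Hypothetical helper: print the Skill on success, or explain the failure on stderr.
fetch_skill() {
  local response status body code

  # -w appends the HTTP status on its own line after the body.
  response="$(curl -sS -w '\n%{http_code}' \
      "https://api.anthropic.com/v1/skills/$1" \
      -H 'anthropic-version: 2026-10-21' \
      -H "Authorization: Bearer $ANTHROPIC_API_KEY")" || return 1
  status="${response##*$'\n'}"
  body="${response%$'\n'*}"

  if [[ "$status" == 200 ]]; then
    printf '%s\n' "$body"
    return 0
  fi

  # Fall back to an empty value when the body is not JSON or lacks the field.
  code="$(jq -r '.error.details.error_code // empty' <<<"$body" 2>/dev/null)" || code=""

  echo "HTTP $status: $(explain_error_code "$code")" >&2
  return 1
}

# Usage:
#   fetch_skill "$SKILL_ID"
```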

## Example

```bash
# Requires SKILL_ID and ANTHROPIC_API_KEY to be set in the environment.
curl "https://api.anthropic.com/v1/skills/$SKILL_ID" \
    -H 'anthropic-version: 2026-10-21' \
    -H "Authorization: Bearer $ANTHROPIC_API_KEY"
```

### Response (200)

```json
{
  "id": "skill_01JAbcdefghijklmnopqrstuvw",
  "created_at": "2024-10-30T23:58:27.427722Z",
  "display_name": "display_name",
  "latest_version_id": "latest_version_id",
  "source": {
    "type": "custom"
  },
  "type": "skill",
  "updated_at": "2024-10-30T23:58:27.427722Z"
}
```

## Example (Claude Platform on AWS)

```bash
# Signs the request with AWS Signature Version 4 (--aws-sigv4 needs curl 7.75.0 or later).
curl "https://aws-external-anthropic.${AWS_REGION}.api.aws/v1/skills/$SKILL_ID" \
    -H 'anthropic-version: 2026-10-21' \
    --aws-sigv4 "aws:amz:${AWS_REGION}:aws-external-anthropic" \
    --user "${AWS_ACCESS_KEY_ID}:${AWS_SECRET_ACCESS_KEY}" \
    -H "x-amz-security-token: $AWS_SESSION_TOKEN" \
    -H "anthropic-workspace-id: $ANTHROPIC_AWS_WORKSPACE_ID"
```

## Example (Google Cloud, Anthropic managed)

```bash
# Authenticates with an access token from Application Default Credentials.
curl "https://claude.googleapis.com/v1/projects/$ANTHROPIC_GOOGLE_CLOUD_PROJECT/locations/global/workspaces/$ANTHROPIC_GOOGLE_CLOUD_WORKSPACE_ID/invoke/v1/skills/$SKILL_ID" \
    -H 'anthropic-version: 2026-10-21' \
    -H "Authorization: Bearer $(gcloud auth application-default print-access-token)"
```

## Example (Microsoft Foundry)

```bash
# Authenticates with the Foundry API key, sent in the api-key header.
curl "https://${ANTHROPIC_FOUNDRY_RESOURCE}.services.ai.azure.com/anthropic/v1/skills/$SKILL_ID" \
    -H 'anthropic-version: 2026-10-21' \
    -H "api-key: $ANTHROPIC_FOUNDRY_API_KEY"
```
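
All four curl examples end in the same `/v1/skills/{skill_id}` path and differ in base URL and authentication. The sketch below factors out the URL part only, using the hosts and environment variables shown in those examples. The `skill_endpoint` helper and its platform labels (`anthropic`, `aws`, `gcp`, `foundry`) are hypothetical.

```bash
#!/usr/bin/env bash

# Hypothetical helper: print the Get Skill URL for a platform label and skill_id.
# The labels are illustrative names, not API values.
skill_endpoint() {
  local platform="$1" skill_id="$2" base
  case "$platform" in
    anthropic)
      base="https://api.anthropic.com" ;;
    aws)
      base="https://aws-external-anthropic.${AWS_REGION}.api.aws" ;;
    gcp)
      base="https://claude.googleapis.com/v1/projects/${ANTHROPIC_GOOGLE_CLOUD_PROJECT}"
      base+="/locations/global/workspaces/${ANTHROPIC_GOOGLE_CLOUD_WORKSPACE_ID}/invoke" ;;
    foundry)
      base="https://${ANTHROPIC_FOUNDRY_RESOURCE}.services.ai.azure.com/anthropic" ;;
    *)
      echo "unknown platform: $platform" >&2
      return 1 ;;
  esac
  printf '%s/v1/skills/%s\n' "$base" "$skill_id"
}

skill_endpoint anthropic "skill_01JAbcdefghijklmnopqrstuvw"
# https://api.anthropic.com/v1/skills/skill_01JAbcdefghijklmnopqrstuvw
```

Authentication stays out of the helper because each platform uses a different mechanism, so the matching flags from the examples above still apply.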