---
title: Get Skill Version
url: https://platform.claude.com/docs/en/api/skills/versions/retrieve
---

# Get Skill Version

**GET** `/v1/skills/{skill_id}/versions/{version}`

Retrieve the metadata for a single version of a skill.

## Path parameters

- `skill_id: string`

  Unique identifier for the skill.

  The format and length of IDs may change over time.

- `version: string`

  Identifies the skill version: a version ID, or the literal `latest` for the skill's most recent version.

  Requests carrying the `skills-2025-10-02` beta header address versions by their Unix epoch timestamp instead (e.g., "1759178010641129").
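
A minimal sketch of how the two path parameters combine, and of a request that addresses a version by timestamp. The function names are hypothetical. Two details are assumptions not stated on this page: that the beta value is sent in a header named `anthropic-beta`, and that the 16-digit timestamp is in microseconds.

```bash
# Hypothetical helper: print the request path.
# $1 = skill ID, $2 = version (defaults to the literal "latest").
skill_version_path() {
  printf '/v1/skills/%s/versions/%s\n' "$1" "${2:-latest}"
}

# Hypothetical helper: fetch a version by its Unix epoch timestamp.
# Assumption: the beta value is sent in the "anthropic-beta" header.
get_version_by_timestamp() {
  curl "https://api.anthropic.com$(skill_version_path "$1" "$2")" \
      -H 'anthropic-version: 2026-10-21' \
      -H 'anthropic-beta: skills-2025-10-02' \
      -H "Authorization: Bearer $ANTHROPIC_API_KEY"
}

# Hypothetical helper: truncate a version timestamp to whole seconds.
# Assumption: the timestamp is in microseconds.
timestamp_seconds() {
  echo $(( $1 / 1000000 ))
}

skill_version_path skill_01JAbcdefghijklmnopqrstuvw
# /v1/skills/skill_01JAbcdefghijklmnopqrstuvw/versions/latest

timestamp_seconds 1759178010641129
# 1759178010
```

The helpers pass IDs through as opaque strings rather than validating them, since their format and length may change.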

## Headers

- `"anthropic-version": optional string`

  The version of the Claude API you want to use.

  Read more about [versioning and our version history](https://platform.claude.com/docs/en/api/versioning?sdk=http).

- `"anthropic-workspace-id": optional string`

  Optional header to select the Workspace for this request. The value is a Workspace ID (for example, `wrkspc_011CZkZaBF1tNoB5wlCeusgy`).

  This header is only needed for credentials that can act on more than one Workspace. A credential that belongs to a specific Workspace may omit it; if the header is sent, its value must match that Workspace.
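
One way to apply this rule is to send the Workspace header only when a Workspace has been chosen. This is a sketch: the function name `get_skill_version` and the environment variable `ANTHROPIC_WORKSPACE_ID` are hypothetical names chosen for illustration.

```bash
# Hypothetical helper: $1 = skill ID, $2 = version ID or "latest".
get_skill_version() {
  skill_id=$1
  version=$2

  # Reuse the positional parameters as the list of curl header arguments.
  set -- -H 'anthropic-version: 2026-10-21' \
         -H "Authorization: Bearer $ANTHROPIC_API_KEY"

  # Assumption: ANTHROPIC_WORKSPACE_ID (hypothetical name) holds a Workspace ID.
  # When it is unset or empty, the header is omitted entirely.
  if [ -n "${ANTHROPIC_WORKSPACE_ID:-}" ]; then
    set -- "$@" -H "anthropic-workspace-id: $ANTHROPIC_WORKSPACE_ID"
  fi

  curl "https://api.anthropic.com/v1/skills/$skill_id/versions/$version" "$@"
}
```

Leaving the variable unset suits a credential tied to one Workspace, and avoids sending a value that does not match it.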

## Returns

- `SkillVersion object`

  - `type: "skill_version"`

    Object type.

    For Skill Versions, this is always `"skill_version"`.

    default: skill_version

  - `id: string`

    Unique identifier for this Skill Version. Use this ID to address the version
    in request paths and to pin it in references.

  - `created_at: string`

    ISO 8601 timestamp of when the skill was created.

    format: date-time

  - `description: string`

    Description of the skill version.

    This is extracted from the `SKILL.md` file in the skill upload.

  - `name: string`

    The Skill's immutable kebab-case slug, set at creation from the `name` field
    in the first upload's `SKILL.md` frontmatter (or from its enclosing
    directory). Every later upload must resolve to the same value. The slug is
    also the top-level directory of the Skill's mounted files and the base name
    of a downloaded archive.

  - `skill_id: string`

    Unique identifier for the skill.

    The format and length of IDs may change over time.
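
Because `id` pins a version, a client can request `latest` once and then reuse the returned `id` in later paths. The sketch below derives such a pinned path from a response body. The function names and the sample `id` and `name` values are hypothetical placeholders, and it assumes requests without the `skills-2025-10-02` beta header, so versions are addressed by ID.

```bash
# Hypothetical helper: print string field $2 from the flat JSON object in $1.
# Assumption: the value contains no escaped double quotes.
json_field() {
  printf '%s\n' "$1" |
    sed -n 's/.*"'"$2"'"[[:space:]]*:[[:space:]]*"\([^"]*\)".*/\1/p'
}

# Hypothetical helper: print the pinned request path for a SkillVersion body,
# or return 1 if the body is some other object type.
pinned_path() {
  [ "$(json_field "$1" type)" = "skill_version" ] || return 1
  printf '/v1/skills/%s/versions/%s\n' \
    "$(json_field "$1" skill_id)" "$(json_field "$1" id)"
}

# Abridged sample body; "id" and "name" are placeholders, not real values.
response='{
  "id": "example-version-id",
  "name": "example-skill",
  "skill_id": "skill_01JAbcdefghijklmnopqrstuvw",
  "type": "skill_version"
}'

pinned_path "$response"
# /v1/skills/skill_01JAbcdefghijklmnopqrstuvw/versions/example-version-id
```

The `sed` extraction keeps the sketch free of dependencies; a JSON parser such as `jq` (for example, `jq -r .id`) is the safer choice for free-text fields like `description`.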

## Errors

In addition to the codes listed in this section, any method can return the general [HTTP errors](https://platform.claude.com/docs/en/api/errors?sdk=http).

Each code below is the value of `error.details.error_code` in the response body.

- `claude_code_key_creator_not_member` (HTTP status 400)

  The API key belongs to the Claude Code workspace, and the user who created it is no longer a member of the organization or of that workspace.

- `organization_on_hold` (HTTP status 400)

  Anthropic has disabled the organization for trust and safety reasons. An organization disabled for any other reason, such as billing, does not get this code. When the response includes `appeal_url`, the organization can appeal at that URL.
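
Both codes share HTTP status 400, so a client has to read `error.details.error_code` to tell them apart. A minimal sketch follows; the function names and messages are hypothetical, the sample body is abridged to the one field named above, and since this page does not say where `appeal_url` is nested, the lookup matches it anywhere in the body.

```bash
# Hypothetical helper: print string field $2 found anywhere in the JSON in $1.
# Assumption: the key appears at most once and its value has no escaped quotes.
find_field() {
  printf '%s\n' "$1" |
    sed -n 's/.*"'"$2"'"[[:space:]]*:[[:space:]]*"\([^"]*\)".*/\1/p'
}

# Hypothetical helper: map an error body to an illustrative message.
explain_error() {
  code=$(find_field "$1" error_code)
  case "$code" in
    claude_code_key_creator_not_member)
      echo "API key creator is no longer a member" ;;
    organization_on_hold)
      # appeal_url is optional, so append it only when present.
      url=$(find_field "$1" appeal_url)
      echo "Organization on hold${url:+, appeal at $url}" ;;
    *)
      echo "See the general HTTP errors" ;;
  esac
}

# Abridged sample body (assumed shape: only error.details.error_code is shown).
explain_error '{"error": {"details": {"error_code": "organization_on_hold"}}}'
# Organization on hold
```

The fallback branch covers responses that carry a different code or no `error_code` at all.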

## Example

```bash
# Set SKILL_ID, VERSION (a version ID or "latest"), and ANTHROPIC_API_KEY first.
curl "https://api.anthropic.com/v1/skills/$SKILL_ID/versions/$VERSION" \
    -H 'anthropic-version: 2026-10-21' \
    -H "Authorization: Bearer $ANTHROPIC_API_KEY"
```

### Response (200)

```json
{
  "id": "id",
  "created_at": "2024-10-30T23:58:27.427722Z",
  "description": "description",
  "name": "name",
  "skill_id": "skill_01JAbcdefghijklmnopqrstuvw",
  "type": "skill_version"
}
```

## Example (Claude Platform on AWS)

```bash
# Signs the request with AWS SigV4; --aws-sigv4 requires curl 7.75.0 or later.
curl "https://aws-external-anthropic.$AWS_REGION.api.aws/v1/skills/$SKILL_ID/versions/$VERSION" \
    -H 'anthropic-version: 2026-10-21' \
    --aws-sigv4 "aws:amz:$AWS_REGION:aws-external-anthropic" \
    --user "$AWS_ACCESS_KEY_ID:$AWS_SECRET_ACCESS_KEY" \
    -H "x-amz-security-token: $AWS_SESSION_TOKEN" \
    -H "anthropic-workspace-id: $ANTHROPIC_AWS_WORKSPACE_ID"
```

## Example (Google Cloud, Anthropic managed)

```bash
# Authenticates with an access token from Application Default Credentials.
curl "https://claude.googleapis.com/v1/projects/$ANTHROPIC_GOOGLE_CLOUD_PROJECT/locations/global/workspaces/$ANTHROPIC_GOOGLE_CLOUD_WORKSPACE_ID/invoke/v1/skills/$SKILL_ID/versions/$VERSION" \
    -H 'anthropic-version: 2026-10-21' \
    -H "Authorization: Bearer $(gcloud auth application-default print-access-token)"
```

## Example (Microsoft Foundry)

```bash
# Authenticates with the Foundry API key in the api-key header.
curl "https://$ANTHROPIC_FOUNDRY_RESOURCE.services.ai.azure.com/anthropic/v1/skills/$SKILL_ID/versions/$VERSION" \
    -H 'anthropic-version: 2026-10-21' \
    -H "api-key: $ANTHROPIC_FOUNDRY_API_KEY"
```