---
title: List Skill Versions
url: https://platform.claude.com/docs/en/api/skills/versions/list
---

# List Skill Versions

**GET** `/v1/skills/{skill_id}/versions`

Lists the versions of a skill, one page at a time.

## Path parameters

- `skill_id: string`

  Unique identifier for the skill.

  The format and length of IDs may change over time.

## Query parameters

- `limit: optional number`

  Number of results to return per page.

  Ranges from `1` to `1000`. Defaults to `20`.

  default: 20, minimum: 1, maximum: 1000

- `page: optional string`

  Pagination token. Set it to the `next_page` value from the previous response to fetch the next page, or omit it to fetch the first page.
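
A minimal sketch of passing both query parameters with `curl`. The function name `list_versions_page` is hypothetical, and the client-side range check simply mirrors the `1` to `1000` bounds on `limit`. The sketch assumes the `page` token is opaque and URL-encodes it rather than splicing it into the URL.

```bash
# Hypothetical helper: fetch a single page of versions.
# Usage: list_versions_page SKILL_ID [LIMIT] [PAGE]
list_versions_page() {
  local skill_id="$1" limit="${2:-20}" page="${3:-}"

  # Accept only integers from 1 to 1000.
  case "$limit" in
    [1-9] | [1-9][0-9] | [1-9][0-9][0-9] | 1000) ;;
    *)
      echo "limit must be an integer from 1 to 1000" >&2
      return 2
      ;;
  esac

  # Collect query arguments; send page only when a token was given.
  # Assumption: the token is opaque, so it is URL-encoded.
  set -- --data-urlencode "limit=$limit"
  if [ -n "$page" ]; then
    set -- "$@" --data-urlencode "page=$page"
  fi

  # -G appends the encoded data to the URL and sends a GET request.
  curl -sS -G "https://api.anthropic.com/v1/skills/$skill_id/versions" \
    -H 'anthropic-version: 2026-10-21' \
    -H "Authorization: Bearer $ANTHROPIC_API_KEY" \
    "$@"
}
```

For example, `list_versions_page "$SKILL_ID" 50` requests the first page with up to 50 results.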

## Headers

- `"anthropic-version": optional string`

  The version of the Claude API you want to use.

  Read more about [versioning and our version history](https://platform.claude.com/docs/en/api/versioning?sdk=http).

- `"anthropic-workspace-id": optional string`

  Optional header to select the Workspace for this request. The value is a Workspace ID (for example, `wrkspc_011CZkZaBF1tNoB5wlCeusgy`).

  Only needed for credentials that can act on more than one Workspace. A credential that belongs to a specific Workspace may omit it; if sent, it must match that Workspace.
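
One way to handle both kinds of credential in a single script is to send `anthropic-workspace-id` only when a Workspace ID is configured. In this sketch, the function `list_versions` and the environment variable `ANTHROPIC_WORKSPACE_ID` are hypothetical names chosen for illustration.

```bash
# Hypothetical helper: list versions, selecting a Workspace only when asked to.
# Usage: list_versions SKILL_ID
list_versions() {
  local skill_id="$1"

  set -- -H 'anthropic-version: 2026-10-21' \
    -H "Authorization: Bearer $ANTHROPIC_API_KEY"

  # ANTHROPIC_WORKSPACE_ID is a hypothetical variable name. Leave it unset
  # or empty for a credential that belongs to a single Workspace.
  if [ -n "${ANTHROPIC_WORKSPACE_ID:-}" ]; then
    set -- "$@" -H "anthropic-workspace-id: $ANTHROPIC_WORKSPACE_ID"
  fi

  curl -sS "https://api.anthropic.com/v1/skills/$skill_id/versions" "$@"
}
```

Omitting the header by default avoids sending a Workspace ID that does not match a Workspace-scoped credential.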

## Returns

- `data: array of SkillVersion`

  List of skills.

  - `type: "skill_version"`

    Object type.

    For Skill Versions, this is always `"skill_version"`.

    default: skill_version

  - `id: string`

    Unique identifier for this Skill Version. Use this ID to address the
    version in paths and to pin it in references.

  - `created_at: string`

    ISO 8601 timestamp of when the skill was created.

    format: date-time

  - `description: string`

    Description of the skill version.

    This is extracted from the SKILL.md file in the skill upload.

  - `name: string`

    The Skill's immutable kebab-case slug, set at creation from the `name` field
    in the first upload's SKILL.md frontmatter (or from its enclosing directory).
    Every later upload must resolve to the same value. The slug is also the
    top-level directory of the Skill's mounted files and the base name of a
    downloaded archive.

  - `skill_id: string`

    Unique identifier for the skill.

    The format and length of IDs may change over time.

- `next_page: string or null`

  Token for fetching the next page of results.

  Pass this value as the `page` parameter of the next request to get the next page. If `null`, there are no more results.
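
A minimal sketch of walking every page by following `next_page` until it is `null`. The function name `list_all_versions` is hypothetical. To stay dependency-free, the sketch extracts the token with `sed` and assumes the token contains no JSON escape sequences; a real JSON parser is the safer choice in production.

```bash
# Hypothetical helper: print the JSON body of every page, in order.
# Usage: list_all_versions SKILL_ID
list_all_versions() {
  local skill_id="$1" page="" body

  while :; do
    # Request the maximum page size; add page on every request after the first.
    set -- --data-urlencode 'limit=1000'
    if [ -n "$page" ]; then
      set -- "$@" --data-urlencode "page=$page"
    fi

    # -f makes curl exit nonzero on HTTP errors, which stops the loop.
    body=$(curl -sS -f -G \
      "https://api.anthropic.com/v1/skills/$skill_id/versions" \
      -H 'anthropic-version: 2026-10-21' \
      -H "Authorization: Bearer $ANTHROPIC_API_KEY" \
      "$@") || return 1
    printf '%s\n' "$body"

    # Capture a string next_page value; null yields an empty result.
    # Assumption: the token contains no JSON escape sequences.
    page=$(printf '%s' "$body" | tr -d '\n' |
      sed -n 's/.*"next_page"[[:space:]]*:[[:space:]]*"\([^"]*\)".*/\1/p')
    [ -n "$page" ] || break
  done
}
```

The loop ends on `next_page` rather than on the length of `data`, because `null` is the documented end-of-results signal.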

## Errors

Any method can also return the general [HTTP errors](https://platform.claude.com/docs/en/api/errors?sdk=http).

Each code below is the value of `error.details.error_code` in the response body.

- `claude_code_key_creator_not_member` (HTTP status 400)

  The API key belongs to the Claude Code workspace, and the user who created it is no longer a member of the organization or of that workspace.

- `organization_on_hold` (HTTP status 400)

  Anthropic has disabled the organization for trust and safety reasons. An organization disabled for any other reason, such as billing, does not get this code. `appeal_url`, when present, is where the organization can appeal.
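
Both codes share HTTP status 400, so a client has to read `error_code` to tell them apart. A rough sketch follows, in which `json_string` and `explain_error` are hypothetical helpers. Because the position of `appeal_url` in the body is not specified here, the sketch matches each key anywhere in the response and assumes the values contain no JSON escape sequences.

```bash
# Hypothetical helper: print the string value of KEY found anywhere in BODY.
# Assumption: the value contains no JSON escape sequences.
# Usage: json_string KEY BODY
json_string() {
  printf '%s' "$2" | tr -d '\n' |
    sed -n "s/.*\"$1\"[[:space:]]*:[[:space:]]*\"\([^\"]*\)\".*/\1/p"
}

# Hypothetical helper: turn an error response body into a short message.
# Usage: explain_error BODY
explain_error() {
  local code appeal_url
  code=$(json_string error_code "$1")

  case "$code" in
    claude_code_key_creator_not_member)
      echo "The API key's creator is no longer a member."
      ;;
    organization_on_hold)
      echo "The organization is on hold."
      # appeal_url is optional, so print it only when present.
      appeal_url=$(json_string appeal_url "$1")
      if [ -n "$appeal_url" ]; then
        echo "Appeal at: $appeal_url"
      fi
      ;;
    *)
      # Anything else is treated as one of the general HTTP errors.
      echo "Unrecognized error code: ${code:-none}"
      ;;
  esac
}
```

Capture the body without `curl -f`, which discards the response body on HTTP errors.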

## Example

```bash
# Fetch the first page of versions for $SKILL_ID, using the default limit of 20.
curl "https://api.anthropic.com/v1/skills/$SKILL_ID/versions" \
    -H 'anthropic-version: 2026-10-21' \
    -H "Authorization: Bearer $ANTHROPIC_API_KEY"
```

### Response (200)

```json
{
  "data": [
    {
      "id": "id",
      "created_at": "2024-10-30T23:58:27.427722Z",
      "description": "description",
      "name": "name",
      "skill_id": "skill_01JAbcdefghijklmnopqrstuvw",
      "type": "skill_version"
    }
  ],
  "next_page": "next_page"
}
```

## Example (Claude Platform on AWS)

```bash
# Sign the request with AWS Signature Version 4 (requires curl 7.75.0 or later).
curl "https://aws-external-anthropic.$AWS_REGION.api.aws/v1/skills/$SKILL_ID/versions" \
    -H 'anthropic-version: 2026-10-21' \
    --aws-sigv4 "aws:amz:$AWS_REGION:aws-external-anthropic" \
    --user "$AWS_ACCESS_KEY_ID:$AWS_SECRET_ACCESS_KEY" \
    -H "x-amz-security-token: $AWS_SESSION_TOKEN" \
    -H "anthropic-workspace-id: $ANTHROPIC_AWS_WORKSPACE_ID"
```

## Example (Google Cloud, Anthropic managed)

```bash
# Authenticate with an Application Default Credentials access token from gcloud.
curl "https://claude.googleapis.com/v1/projects/$ANTHROPIC_GOOGLE_CLOUD_PROJECT/locations/global/workspaces/$ANTHROPIC_GOOGLE_CLOUD_WORKSPACE_ID/invoke/v1/skills/$SKILL_ID/versions" \
    -H 'anthropic-version: 2026-10-21' \
    -H "Authorization: Bearer $(gcloud auth application-default print-access-token)"
```

## Example (Microsoft Foundry)

```bash
# Authenticate with the Foundry API key in the api-key header.
curl "https://$ANTHROPIC_FOUNDRY_RESOURCE.services.ai.azure.com/anthropic/v1/skills/$SKILL_ID/versions" \
    -H 'anthropic-version: 2026-10-21' \
    -H "api-key: $ANTHROPIC_FOUNDRY_API_KEY"
```
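
All four examples end in the same `/v1/skills/{skill_id}/versions` path and differ in base URL and authentication. A small sketch of selecting the URL per platform follows; the function `versions_endpoint` and the labels `anthropic`, `aws`, `gcp`, and `foundry` are hypothetical, while the URLs and variables come from the examples.

```bash
# Hypothetical helper: print the endpoint URL for a platform.
# The platform labels are illustrative, not official identifiers.
# Usage: versions_endpoint PLATFORM SKILL_ID
versions_endpoint() {
  local platform="$1" skill_id="$2" base

  case "$platform" in
    anthropic)
      base="https://api.anthropic.com"
      ;;
    aws)
      base="https://aws-external-anthropic.$AWS_REGION.api.aws"
      ;;
    gcp)
      base="https://claude.googleapis.com/v1/projects/$ANTHROPIC_GOOGLE_CLOUD_PROJECT"
      base="$base/locations/global/workspaces/$ANTHROPIC_GOOGLE_CLOUD_WORKSPACE_ID/invoke"
      ;;
    foundry)
      base="https://$ANTHROPIC_FOUNDRY_RESOURCE.services.ai.azure.com/anthropic"
      ;;
    *)
      echo "unknown platform: $platform" >&2
      return 2
      ;;
  esac

  # The path suffix is the same on every platform.
  printf '%s/v1/skills/%s/versions\n' "$base" "$skill_id"
}
```

The function covers only the URL; each platform still needs its own authentication options.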