---
title: List Skills
url: https://platform.claude.com/docs/en/api/skills/list
---

# List Skills

**GET** `/v1/skills`

Returns a paginated list of Skills, optionally filtered by source.

## Query parameters

- `limit: optional number`

  Number of results to return per page.

  Ranges from `1` to `1000`. Defaults to `20`.

  default: 20, minimum: 1, maximum: 1000

- `page: optional string`

  Pagination token for fetching a specific page of results.

  Pass the `next_page` value from a previous response to fetch the page that follows it.

- `source: optional string`

  Filter Skills by source.

  If provided, only Skills from the specified source are returned:

  * `"custom"`: return only user-created Skills
  * `"anthropic"`: return only Anthropic-created Skills
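
The query parameters above can be combined as in this minimal sketch. The `list_skills` helper and its argument order are hypothetical. The URL and headers are taken from the main example on this page, and `ANTHROPIC_API_KEY` is assumed to be set.

```bash
# list_skills is a hypothetical helper, not part of the API.
# Usage: list_skills [limit] [source] [page]
list_skills() {
  local limit="${1:-20}" skill_source="${2:-}" page="${3:-}"

  # Reject anything outside the documented range of 1 to 1000.
  if ! [[ $limit =~ ^[1-9][0-9]*$ ]] || (( limit > 1000 )); then
    echo "limit must be an integer from 1 to 1000" >&2
    return 2
  fi

  # Send the optional parameters only when a value was given.
  local args=(--data-urlencode "limit=$limit")
  if [[ -n $skill_source ]]; then args+=(--data-urlencode "source=$skill_source"); fi
  if [[ -n $page ]]; then args+=(--data-urlencode "page=$page"); fi

  # -G appends the encoded values to the URL as a query string.
  # Assumption: ANTHROPIC_API_KEY is set in the environment.
  curl -sS -G https://api.anthropic.com/v1/skills "${args[@]}" \
    -H 'anthropic-version: 2026-10-21' \
    -H "Authorization: Bearer $ANTHROPIC_API_KEY"
}
```

For example, `list_skills 50 custom` requests up to 50 user-created Skills. Using `--data-urlencode` avoids assuming that the `page` token is already URL-safe.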

## Headers

- `"anthropic-version": optional string`

  The version of the Claude API you want to use.

  Read more about [versioning and the version history](https://platform.claude.com/docs/en/api/versioning?sdk=http).

- `"anthropic-workspace-id": optional string`

  Selects the Workspace for this request. The value is a Workspace ID (for example, `wrkspc_011CZkZaBF1tNoB5wlCeusgy`).

  Only needed for credentials that can act on more than one Workspace. A credential that belongs to a specific Workspace may omit it; if sent, it must match that Workspace.
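
One way to handle both kinds of credential is to send `anthropic-workspace-id` only when a Workspace ID is supplied. In this sketch, the `list_skills_in_workspace` helper is hypothetical and `ANTHROPIC_API_KEY` is assumed to be set.

```bash
# list_skills_in_workspace is a hypothetical helper, not part of the API.
# Usage: list_skills_in_workspace [workspace_id]
list_skills_in_workspace() {
  local workspace_id="${1:-}"

  # Assumption: ANTHROPIC_API_KEY is set in the environment.
  local headers=(
    -H 'anthropic-version: 2026-10-21'
    -H "Authorization: Bearer $ANTHROPIC_API_KEY"
  )

  # Add the Workspace header only when the caller selects a Workspace.
  if [[ -n $workspace_id ]]; then
    headers+=(-H "anthropic-workspace-id: $workspace_id")
  fi

  curl -sS https://api.anthropic.com/v1/skills "${headers[@]}"
}
```

A credential that can act on several Workspaces would call `list_skills_in_workspace wrkspc_011CZkZaBF1tNoB5wlCeusgy`, while one tied to a single Workspace can call the helper with no argument.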

## Returns

- `data: array of Skill`

  The Skills on the current page.

  - `type: "skill"`

    Object type.

    For Skills, this is always `"skill"`.

    default: skill

  - `id: string`

    Unique identifier for the Skill.

    The format and length of IDs may change over time.

  - `created_at: string`

    ISO 8601 timestamp of when the Skill was created.

    format: date-time

  - `display_name: string`

    Human-readable, single-line label for the Skill. Maximum 255 characters. Not unique.

    Always set: if omitted at creation, it is derived from the `name` field in the `SKILL.md` frontmatter.

  - `latest_version_id: string`

    ID of the newest Skill Version, which is the version that `latest` references resolve to. Always set, because a Skill holds at least one version.

  - `source: SkillSource`

    Where the Skill comes from, as an object whose `type` field identifies the source.

    - `type: "custom" or "anthropic" or "anthropic_example" or "plugin"`

      Where the Skill comes from.

      Possible values:

      * `"custom"`: authored by the platform user; private to their workspace
      * `"anthropic"`: published by Anthropic; shared and read-only
      * `"anthropic_example"`: Anthropic-published sample Skill
      * `"plugin"`: resolved from an installed plugin

  - `updated_at: string`

    ISO 8601 timestamp of when the Skill was last updated.

    format: date-time

- `next_page: string or null`

  Token for fetching the next page of results.

  If `null`, there are no more results. Otherwise, pass this value as the `page` parameter in the next request to get the next page.
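
To collect every Skill, a client can keep passing `next_page` back as `page` until it is `null`. This is a minimal sketch: the `list_all_skill_ids` helper is hypothetical, and it assumes that `jq` is installed and `ANTHROPIC_API_KEY` is set.

```bash
# list_all_skill_ids is a hypothetical helper, not part of the API.
# Assumptions: jq is installed and ANTHROPIC_API_KEY is set.
list_all_skill_ids() {
  local page="" body args
  while :; do
    # Request the maximum page size; add the token after the first request.
    args=(--data-urlencode 'limit=1000')
    if [[ -n $page ]]; then args+=(--data-urlencode "page=$page"); fi

    # --fail makes curl exit non-zero on HTTP status 400 or above.
    body=$(curl -sS --fail -G https://api.anthropic.com/v1/skills "${args[@]}" \
      -H 'anthropic-version: 2026-10-21' \
      -H "Authorization: Bearer $ANTHROPIC_API_KEY") || return 1

    # Print one Skill ID per line.
    jq -r '.data[].id' <<< "$body" || return 1

    # A null next_page yields an empty string, which ends the loop.
    page=$(jq -r '.next_page // empty' <<< "$body") || return 1
    [[ -n $page ]] || break
  done
}
```

The loop stops on `next_page` rather than on the number of items returned, since a `null` token is the documented signal that no results remain.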

## Errors

Each code below is the value of `error.details.error_code` in the response body. Like any method, this one can also return the general [HTTP errors](https://platform.claude.com/docs/en/api/errors?sdk=http).

- `claude_code_key_creator_not_member` (HTTP status 400)

  The API key belongs to the Claude Code workspace, and the user who created it is no longer a member of the organization or of that workspace.

- `organization_on_hold` (HTTP status 400)

  Anthropic has disabled the organization for trust and safety reasons. An organization disabled for any other reason, such as billing, does not get this code. `appeal_url`, when present, is where the organization can appeal.
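
Both codes share HTTP status 400, so a client has to branch on `error.details.error_code` to tell them apart. In this sketch, the `explain_skills_error` helper and its messages are hypothetical, and `jq` is assumed to be installed.

```bash
# explain_skills_error is a hypothetical helper, not part of the API.
# Reads an error response body on stdin and prints a short explanation.
# Assumption: jq is installed.
explain_skills_error() {
  local body code
  body=$(cat)
  code=$(jq -r '.error.details.error_code // empty' <<< "$body")

  case "$code" in
    claude_code_key_creator_not_member)
      echo "API key creator is no longer a member of the organization or workspace"
      ;;
    organization_on_hold)
      echo "Organization is on hold"
      ;;
    *)
      # No endpoint-specific code matched; treat it as a general HTTP error.
      echo "Other error"
      ;;
  esac
}
```

When capturing the body for this helper, leave out curl's `--fail` option, which suppresses the response body on HTTP status 400 or above.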

## Example

```bash
curl https://api.anthropic.com/v1/skills \
    -H 'anthropic-version: 2026-10-21' \
    -H "Authorization: Bearer $ANTHROPIC_API_KEY"
```

### Response (200)

```json
{
  "data": [
    {
      "id": "skill_01JAbcdefghijklmnopqrstuvw",
      "created_at": "2024-10-30T23:58:27.427722Z",
      "display_name": "display_name",
      "latest_version_id": "latest_version_id",
      "source": {
        "type": "custom"
      },
      "type": "skill",
      "updated_at": "2024-10-30T23:58:27.427722Z"
    }
  ],
  "next_page": "next_page"
}
```
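
The `source` query parameter lists only `"custom"` and `"anthropic"`, while `source.type` in the response has four possible values. A response like the one above can be filtered on the client instead, as in this sketch. The `skills_by_source` helper is hypothetical, and `jq` is assumed to be installed.

```bash
# skills_by_source is a hypothetical helper, not part of the API.
# Reads a List Skills response on stdin and prints one tab-separated row
# (id, latest_version_id, display_name) per Skill with the given source type.
# Assumption: jq is installed.
skills_by_source() {
  jq -r --arg wanted "$1" '
    .data[]
    | select(.source.type == $wanted)
    | [.id, .latest_version_id, .display_name]
    | @tsv
  '
}
```

For example, piping a response into `skills_by_source plugin` keeps only Skills resolved from installed plugins. Each row starts with `id` because `display_name` is not unique.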

## Example (Claude Platform on AWS)

```bash
# The x-amz-security-token header applies to temporary AWS credentials.
curl "https://aws-external-anthropic.${AWS_REGION}.api.aws/v1/skills" \
    -H 'anthropic-version: 2026-10-21' \
    --aws-sigv4 "aws:amz:$AWS_REGION:aws-external-anthropic" \
    --user "$AWS_ACCESS_KEY_ID:$AWS_SECRET_ACCESS_KEY" \
    -H "x-amz-security-token: $AWS_SESSION_TOKEN" \
    -H "anthropic-workspace-id: $ANTHROPIC_AWS_WORKSPACE_ID"
```

## Example (Google Cloud, Anthropic managed)

```bash
curl "https://claude.googleapis.com/v1/projects/${ANTHROPIC_GOOGLE_CLOUD_PROJECT}/locations/global/workspaces/${ANTHROPIC_GOOGLE_CLOUD_WORKSPACE_ID}/invoke/v1/skills" \
    -H 'anthropic-version: 2026-10-21' \
    -H "Authorization: Bearer $(gcloud auth application-default print-access-token)"
```

## Example (Microsoft Foundry)

```bash
curl "https://${ANTHROPIC_FOUNDRY_RESOURCE}.services.ai.azure.com/anthropic/v1/skills" \
    -H 'anthropic-version: 2026-10-21' \
    -H "api-key: $ANTHROPIC_FOUNDRY_API_KEY"
```