---
title: Versions
url: https://platform.claude.com/docs/en/api/skills/versions
---

# Versions

## Create Skill Version

**POST** `/v1/skills/{skill_id}/versions`

Uploads files as a new version of an existing skill.

### Path parameters

- `skill_id: string`

  Unique identifier for the skill.

  The format and length of IDs may change over time.

### Headers

- `"anthropic-version": optional string`

  The version of the Claude API you want to use.

  Read more about [versioning and our version history](https://platform.claude.com/docs/en/api/versioning?sdk=http).

- `"anthropic-workspace-id": optional string`

  Optional header to select the Workspace for this request. The value is a Workspace ID (for example, `wrkspc_011CZkZaBF1tNoB5wlCeusgy`).

  Only needed for credentials that can act on more than one Workspace. A credential that belongs to a specific Workspace may omit it; if sent, it must match that Workspace.
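
A minimal sketch of sending these headers from a script, adding `anthropic-workspace-id` only when a Workspace is configured. The `skills_api` function and the `ANTHROPIC_WORKSPACE_ID` variable are hypothetical names used for illustration.

```bash
# Hypothetical wrapper, not part of the API.
# Usage: skills_api PATH [extra curl arguments...]
skills_api() {
  local api_path="$1"
  shift

  # Assumption: ANTHROPIC_WORKSPACE_ID is an illustrative variable name.
  # Leave it unset for credentials that belong to a single Workspace.
  if [ -n "${ANTHROPIC_WORKSPACE_ID:-}" ]; then
    set -- "$@" -H "anthropic-workspace-id: $ANTHROPIC_WORKSPACE_ID"
  fi

  curl -sS "https://api.anthropic.com$api_path" \
    -H 'anthropic-version: 2026-10-21' \
    -H "Authorization: Bearer $ANTHROPIC_API_KEY" \
    "$@"
}
```

For example, `skills_api "/v1/skills/$SKILL_ID/versions"` lists a skill's versions with or without the Workspace header, depending on the environment.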

### Body parameters (form-data)

- `"files[]": array of file`

  Files to upload for the skill.

  All files must be in the same top-level directory, and that directory must contain a `SKILL.md` file at its root.
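
A minimal sketch of uploading a whole skill directory, with one `files[]` part per file. By default curl sends only each file's base name, so the sketch sets `filename=` to a path that starts with the top-level directory, assuming the API reads the directory layout from that value. `create_skill_version` is a hypothetical helper.

```bash
# Hypothetical helper, not part of the API.
# Usage: create_skill_version SKILL_ID DIRECTORY
create_skill_version() {
  local skill_id="$1" dir="${2%/}" base file

  # SKILL.md must sit at the root of the top-level directory.
  if [ ! -f "$dir/SKILL.md" ]; then
    echo "no SKILL.md at the root of $dir" >&2
    return 1
  fi
  base=$(basename "$dir")

  # Collect one -F argument per file in the positional parameters.
  # Assumption: the part's filename carries the relative path, and file
  # names contain no newlines, commas, semicolons, or double quotes.
  set --
  while IFS= read -r file; do
    set -- "$@" -F "files[]=@$file;filename=$base/${file#"$dir"/}"
  done <<EOF
$(find "$dir" -type f | sort)
EOF

  # -F makes curl send a multipart/form-data POST.
  curl -sS "https://api.anthropic.com/v1/skills/$skill_id/versions" \
    -H 'anthropic-version: 2026-10-21' \
    -H "Authorization: Bearer $ANTHROPIC_API_KEY" \
    "$@"
}
```

For a hypothetical directory `my-skill`, `create_skill_version "$SKILL_ID" ./my-skill` sends `SKILL.md` as `my-skill/SKILL.md`.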

### Returns

- `SkillVersion object`

  - `type: "skill_version"`

    Object type.

    For Skill Versions, this is always `"skill_version"`.

    default: skill_version

  - `id: string`

    Unique identifier for this Skill Version. Use it to address the version in
    request paths and to pin the version in references.

  - `created_at: string`

    ISO 8601 timestamp of when the skill was created.

    format: date-time

  - `description: string`

    Description of the skill version.

    This is extracted from the SKILL.md file in the skill upload.

  - `name: string`

    The Skill's immutable kebab-case slug, set at creation from the `name` in
    the first upload's SKILL.md frontmatter (or from its enclosing directory).
    Every later upload must resolve to the same value. The slug is also the
    top-level directory of the Skill's mounted files and the base name of a
    downloaded archive.

  - `skill_id: string`

    Unique identifier for the skill.

    The format and length of IDs may change over time.
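
Because every upload must resolve to the same `name`, a local check before uploading can catch a mismatch early. This is a rough sketch, assuming an unquoted single-line `name:` in the frontmatter and a fallback to the directory name when it is missing; the server's exact resolution rules may differ. Both function names are hypothetical.

```bash
# Hypothetical helper: approximates the name an upload would resolve to.
local_skill_name() {
  local dir="${1%/}" name

  # Read "name:" only from the frontmatter block between the --- lines.
  # Assumption: the value is unquoted and fits on one line.
  name=$(awk '
    NR == 1 { if ($0 != "---") exit; next }
    $0 == "---" { exit }
    /^name:/ { sub(/^name:[ \t]*/, ""); print; exit }
  ' "$dir/SKILL.md")

  # Assumption: the enclosing directory is used when no name is found.
  printf '%s\n' "${name:-$(basename "$dir")}"
}

# Hypothetical helper: fails when the local name differs from the existing one.
# Usage: check_skill_name DIRECTORY EXPECTED_NAME
check_skill_name() {
  local actual
  actual=$(local_skill_name "$1")
  if [ "$actual" != "$2" ]; then
    echo "name mismatch: expected $2, got $actual" >&2
    return 1
  fi
}
```

Pass the `name` returned for any existing version of the skill as the expected value.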

### Errors

Any method can also return the general [HTTP errors](https://platform.claude.com/docs/en/api/errors?sdk=http).

Each code below is the value of `error.details.error_code` in the response body.

- `claude_code_key_creator_not_member` (HTTP status 400)

  The API key belongs to the Claude Code workspace, and the user who created it is no longer a member of the organization or of that workspace.

- `cmek_key_disabled` (HTTP status 400)

  The workspace's customer-managed encryption key is disabled or revoked. Re-enable the key, then retry.

- `cmek_key_network_blocked` (HTTP status 400)

  The key management service's network access controls blocked the request to the workspace's customer-managed encryption key. The key itself may be healthy.

- `organization_on_hold` (HTTP status 400)

  Anthropic has disabled the organization for trust and safety reasons. An organization disabled for any other reason, such as billing, does not get this code. `appeal_url`, when present, is where the organization can appeal.

- `storage_quota_exceeded` (HTTP status 400)

  The organization's file storage quota is exhausted. Delete files to free up space, then retry the upload.

- `cmek_context_unavailable` (HTTP status 503)

  The workspace's encryption settings could not be read, so the request was refused. Retry in a few minutes.
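
Of the codes above, `cmek_context_unavailable` is the one documented as worth retrying after a wait. A minimal sketch of a request loop that retries only that code follows. The function name, the three-attempt limit, and the `RETRY_DELAY` variable (default 120 seconds) are illustrative assumptions.

```bash
# Hypothetical helper, not part of the API.
# Usage: request_with_retry URL [extra curl arguments...]
request_with_retry() {
  local attempt=1 response http_status body code
  while :; do
    # -w appends the HTTP status on its own final line.
    response=$(curl -sS -w '\n%{http_code}' "$@") || return 1
    http_status=$(printf '%s\n' "$response" | tail -n 1)
    body=$(printf '%s\n' "$response" | sed '$d')

    if [ "$http_status" = 200 ]; then
      printf '%s\n' "$body"
      return 0
    fi

    # Simple text match for error.details.error_code; a JSON parser is sturdier.
    code=$(printf '%s\n' "$body" |
      sed -n 's/.*"error_code"[[:space:]]*:[[:space:]]*"\([^"]*\)".*/\1/p')

    # Assumption: three attempts in total; every other error fails at once.
    if [ "$code" != cmek_context_unavailable ] || [ "$attempt" -ge 3 ]; then
      echo "HTTP $http_status: ${code:-no error_code}" >&2
      return 1
    fi
    sleep "${RETRY_DELAY:-120}"
    attempt=$((attempt + 1))
  done
}
```

The loop branches on the error code rather than the status because several unrelated failures share HTTP status 400.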

### Example

```bash
curl https://api.anthropic.com/v1/skills/$SKILL_ID/versions \
    -H 'Content-Type: multipart/form-data' \
    -H 'anthropic-version: 2026-10-21' \
    -H "Authorization: Bearer $ANTHROPIC_API_KEY" \
    -F 'files[]=@/path/to/file'
```

#### Response (200)

```json
{
  "id": "id",
  "created_at": "2024-10-30T23:58:27.427722Z",
  "description": "description",
  "name": "name",
  "skill_id": "skill_01JAbcdefghijklmnopqrstuvw",
  "type": "skill_version"
}
```

### Example (Claude Platform on AWS)

```bash
curl https://aws-external-anthropic.$AWS_REGION.api.aws/v1/skills/$SKILL_ID/versions \
    -H 'Content-Type: multipart/form-data' \
    -H 'anthropic-version: 2026-10-21' \
    -H "Authorization: Bearer $ANTHROPIC_AWS_API_KEY" \
    -H "anthropic-workspace-id: $ANTHROPIC_AWS_WORKSPACE_ID" \
    -F 'files[]=@/path/to/file'
```

### Example (Google Cloud, Anthropic managed)

```bash
curl https://claude.googleapis.com/v1/projects/$ANTHROPIC_GOOGLE_CLOUD_PROJECT/locations/global/workspaces/$ANTHROPIC_GOOGLE_CLOUD_WORKSPACE_ID/invoke/v1/skills/$SKILL_ID/versions \
    -H 'Content-Type: multipart/form-data' \
    -H 'anthropic-version: 2026-10-21' \
    -H "Authorization: Bearer $(gcloud auth application-default print-access-token)" \
    -F 'files[]=@/path/to/file'
```

### Example (Microsoft Foundry)

```bash
curl https://$ANTHROPIC_FOUNDRY_RESOURCE.services.ai.azure.com/anthropic/v1/skills/$SKILL_ID/versions \
    -H 'Content-Type: multipart/form-data' \
    -H 'anthropic-version: 2026-10-21' \
    -H "api-key: $ANTHROPIC_FOUNDRY_API_KEY" \
    -F 'files[]=@/path/to/file'
```

## List Skill Versions

**GET** `/v1/skills/{skill_id}/versions`

Lists the versions of a skill, one page at a time.

### Path parameters

- `skill_id: string`

  Unique identifier for the skill.

  The format and length of IDs may change over time.

### Query parameters

- `limit: optional number`

  Number of results to return per page.

  Ranges from `1` to `1000`. Defaults to `20`.

  default: 20, minimum: 1, maximum: 1000

- `page: optional string`

  Set to the `next_page` token from the previous response to fetch the next page.

### Headers

- `"anthropic-version": optional string`

  The version of the Claude API you want to use.

  Read more about [versioning and our version history](https://platform.claude.com/docs/en/api/versioning?sdk=http).

- `"anthropic-workspace-id": optional string`

  Optional header to select the Workspace for this request. The value is a Workspace ID (for example, `wrkspc_011CZkZaBF1tNoB5wlCeusgy`).

  Only needed for credentials that can act on more than one Workspace. A credential that belongs to a specific Workspace may omit it; if sent, it must match that Workspace.

### Returns

- `data: array of SkillVersion`

  List of skill versions.

  - `type: "skill_version"`

    Object type.

    For Skill Versions, this is always `"skill_version"`.

    default: skill_version

  - `id: string`

    Unique identifier for this Skill Version. Use it to address the version in
    request paths and to pin the version in references.

  - `created_at: string`

    ISO 8601 timestamp of when the skill was created.

    format: date-time

  - `description: string`

    Description of the skill version.

    This is extracted from the SKILL.md file in the skill upload.

  - `name: string`

    The Skill's immutable kebab-case slug, set at creation from the `name` in
    the first upload's SKILL.md frontmatter (or from its enclosing directory).
    Every later upload must resolve to the same value. The slug is also the
    top-level directory of the Skill's mounted files and the base name of a
    downloaded archive.

  - `skill_id: string`

    Unique identifier for the skill.

    The format and length of IDs may change over time.

- `next_page: string or null`

  Token for fetching the next page of results.

  Pass this value as the `page` parameter of the next request. If `null`, there are no more results.
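
A minimal sketch of following `next_page` until it is `null`, printing every version ID. `list_skill_version_ids` is a hypothetical helper, the page size of `100` is an arbitrary value within the allowed range, and the JSON is read with simple text matching to avoid extra dependencies.

```bash
# Hypothetical helper, not part of the API.
# Usage: list_skill_version_ids SKILL_ID
list_skill_version_ids() {
  local skill_id="$1" page="" body
  while :; do
    # Assumption: 100 is an arbitrary page size between 1 and 1000.
    set -- --data-urlencode "limit=100"
    if [ -n "$page" ]; then
      set -- "$@" --data-urlencode "page=$page"
    fi

    # -G sends the data as a query string on a GET request.
    body=$(curl -fsS -G "https://api.anthropic.com/v1/skills/$skill_id/versions" \
      -H 'anthropic-version: 2026-10-21' \
      -H "Authorization: Bearer $ANTHROPIC_API_KEY" \
      "$@") || return 1

    # Print the value of each "id" field (this does not match "skill_id").
    printf '%s\n' "$body" |
      grep -o '"id"[[:space:]]*:[[:space:]]*"[^"]*"' | cut -d'"' -f4

    # A null next_page has no quoted value, so page comes back empty.
    page=$(printf '%s\n' "$body" |
      sed -n 's/.*"next_page"[[:space:]]*:[[:space:]]*"\([^"]*\)".*/\1/p')
    [ -n "$page" ] || break
  done
}
```

The token is treated as opaque and URL-encoded before it is sent back.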

### Errors

Any method can also return the general [HTTP errors](https://platform.claude.com/docs/en/api/errors?sdk=http).

Each code below is the value of `error.details.error_code` in the response body.

- `claude_code_key_creator_not_member` (HTTP status 400)

  The API key belongs to the Claude Code workspace, and the user who created it is no longer a member of the organization or of that workspace.

- `organization_on_hold` (HTTP status 400)

  Anthropic has disabled the organization for trust and safety reasons. An organization disabled for any other reason, such as billing, does not get this code. `appeal_url`, when present, is where the organization can appeal.

### Example

```bash
curl https://api.anthropic.com/v1/skills/$SKILL_ID/versions \
    -H 'anthropic-version: 2026-10-21' \
    -H "Authorization: Bearer $ANTHROPIC_API_KEY"
```

#### Response (200)

```json
{
  "data": [
    {
      "id": "id",
      "created_at": "2024-10-30T23:58:27.427722Z",
      "description": "description",
      "name": "name",
      "skill_id": "skill_01JAbcdefghijklmnopqrstuvw",
      "type": "skill_version"
    }
  ],
  "next_page": "next_page"
}
```

### Example (Claude Platform on AWS)

```bash
curl https://aws-external-anthropic.$AWS_REGION.api.aws/v1/skills/$SKILL_ID/versions \
    -H 'anthropic-version: 2026-10-21' \
    --aws-sigv4 "aws:amz:$AWS_REGION:aws-external-anthropic" \
    --user "$AWS_ACCESS_KEY_ID:$AWS_SECRET_ACCESS_KEY" \
    -H "x-amz-security-token: $AWS_SESSION_TOKEN" \
    -H "anthropic-workspace-id: $ANTHROPIC_AWS_WORKSPACE_ID"
```

### Example (Google Cloud, Anthropic managed)

```bash
curl https://claude.googleapis.com/v1/projects/$ANTHROPIC_GOOGLE_CLOUD_PROJECT/locations/global/workspaces/$ANTHROPIC_GOOGLE_CLOUD_WORKSPACE_ID/invoke/v1/skills/$SKILL_ID/versions \
    -H 'anthropic-version: 2026-10-21' \
    -H "Authorization: Bearer $(gcloud auth application-default print-access-token)"
```

### Example (Microsoft Foundry)

```bash
curl https://$ANTHROPIC_FOUNDRY_RESOURCE.services.ai.azure.com/anthropic/v1/skills/$SKILL_ID/versions \
    -H 'anthropic-version: 2026-10-21' \
    -H "api-key: $ANTHROPIC_FOUNDRY_API_KEY"
```

## Get Skill Version

**GET** `/v1/skills/{skill_id}/versions/{version}`

Retrieves a single version of a skill.

### Path parameters

- `skill_id: string`

  Unique identifier for the skill.

  The format and length of IDs may change over time.

- `version: string`

  Identifies the skill version: a version ID, or the literal `latest` for the skill's most recent version.

  Requests that send the `skills-2025-10-02` beta header identify versions by Unix epoch timestamp instead (for example, `1759178010641129`).
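
The example timestamp has 16 digits, which suggests microseconds rather than seconds; the unit is an inference, not something this page states. Under that assumption, a small sketch for reading such a version as a UTC time (`timestamp_version_to_utc` is a hypothetical name, and `date -d` is the GNU form):

```bash
# Hypothetical helper, not part of the API.
timestamp_version_to_utc() {
  # Assumption: the value is in microseconds, so dropping the last
  # six digits leaves whole seconds.
  local seconds="${1%??????}"
  date -u -d "@$seconds" +%Y-%m-%dT%H:%M:%SZ
}

timestamp_version_to_utc 1759178010641129  # prints 2025-09-29T20:33:30Z
```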

### Headers

- `"anthropic-version": optional string`

  The version of the Claude API you want to use.

  Read more about [versioning and our version history](https://platform.claude.com/docs/en/api/versioning?sdk=http).

- `"anthropic-workspace-id": optional string`

  Optional header to select the Workspace for this request. The value is a Workspace ID (for example, `wrkspc_011CZkZaBF1tNoB5wlCeusgy`).

  Only needed for credentials that can act on more than one Workspace. A credential that belongs to a specific Workspace may omit it; if sent, it must match that Workspace.

### Returns

- `SkillVersion object`

  - `type: "skill_version"`

    Object type.

    For Skill Versions, this is always `"skill_version"`.

    default: skill_version

  - `id: string`

    Unique identifier for this Skill Version. Use it to address the version in
    request paths and to pin the version in references.

  - `created_at: string`

    ISO 8601 timestamp of when the skill was created.

    format: date-time

  - `description: string`

    Description of the skill version.

    This is extracted from the SKILL.md file in the skill upload.

  - `name: string`

    The Skill's immutable kebab-case slug, set at creation from the `name` in
    the first upload's SKILL.md frontmatter (or from its enclosing directory).
    Every later upload must resolve to the same value. The slug is also the
    top-level directory of the Skill's mounted files and the base name of a
    downloaded archive.

  - `skill_id: string`

    Unique identifier for the skill.

    The format and length of IDs may change over time.
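
`latest` moves whenever a new version is created, while the returned `id` keeps pointing at one version. A minimal sketch of resolving `latest` to an ID that can be pinned, using a hypothetical `resolve_latest_version` helper and simple text matching on the JSON:

```bash
# Hypothetical helper, not part of the API.
# Usage: resolve_latest_version SKILL_ID
resolve_latest_version() {
  local body

  # -f makes curl exit non-zero on HTTP errors.
  body=$(curl -fsS "https://api.anthropic.com/v1/skills/$1/versions/latest" \
    -H 'anthropic-version: 2026-10-21' \
    -H "Authorization: Bearer $ANTHROPIC_API_KEY") || return 1

  # Print the "id" field (this does not match "skill_id").
  printf '%s\n' "$body" |
    sed -n 's/.*"id"[[:space:]]*:[[:space:]]*"\([^"]*\)".*/\1/p'
}
```

For example, `VERSION=$(resolve_latest_version "$SKILL_ID")` stores an ID that later requests can use as the `version` path parameter.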

### Errors

Any method can also return the general [HTTP errors](https://platform.claude.com/docs/en/api/errors?sdk=http).

Each code below is the value of `error.details.error_code` in the response body.

- `claude_code_key_creator_not_member` (HTTP status 400)

  The API key belongs to the Claude Code workspace, and the user who created it is no longer a member of the organization or of that workspace.

- `organization_on_hold` (HTTP status 400)

  Anthropic has disabled the organization for trust and safety reasons. An organization disabled for any other reason, such as billing, does not get this code. `appeal_url`, when present, is where the organization can appeal.

### Example

```bash
curl https://api.anthropic.com/v1/skills/$SKILL_ID/versions/$VERSION \
    -H 'anthropic-version: 2026-10-21' \
    -H "Authorization: Bearer $ANTHROPIC_API_KEY"
```

#### Response (200)

```json
{
  "id": "id",
  "created_at": "2024-10-30T23:58:27.427722Z",
  "description": "description",
  "name": "name",
  "skill_id": "skill_01JAbcdefghijklmnopqrstuvw",
  "type": "skill_version"
}
```

### Example (Claude Platform on AWS)

```bash
curl https://aws-external-anthropic.$AWS_REGION.api.aws/v1/skills/$SKILL_ID/versions/$VERSION \
    -H 'anthropic-version: 2026-10-21' \
    --aws-sigv4 "aws:amz:$AWS_REGION:aws-external-anthropic" \
    --user "$AWS_ACCESS_KEY_ID:$AWS_SECRET_ACCESS_KEY" \
    -H "x-amz-security-token: $AWS_SESSION_TOKEN" \
    -H "anthropic-workspace-id: $ANTHROPIC_AWS_WORKSPACE_ID"
```

### Example (Google Cloud, Anthropic managed)

```bash
curl https://claude.googleapis.com/v1/projects/$ANTHROPIC_GOOGLE_CLOUD_PROJECT/locations/global/workspaces/$ANTHROPIC_GOOGLE_CLOUD_WORKSPACE_ID/invoke/v1/skills/$SKILL_ID/versions/$VERSION \
    -H 'anthropic-version: 2026-10-21' \
    -H "Authorization: Bearer $(gcloud auth application-default print-access-token)"
```

### Example (Microsoft Foundry)

```bash
curl https://$ANTHROPIC_FOUNDRY_RESOURCE.services.ai.azure.com/anthropic/v1/skills/$SKILL_ID/versions/$VERSION \
    -H 'anthropic-version: 2026-10-21' \
    -H "api-key: $ANTHROPIC_FOUNDRY_API_KEY"
```

## Delete Skill Version

**DELETE** `/v1/skills/{skill_id}/versions/{version}`

Deletes a single version of a skill.

### Path parameters

- `skill_id: string`

  Unique identifier for the skill.

  The format and length of IDs may change over time.

- `version: string`

  Identifies the skill version by its version ID.

  Requests that send the `skills-2025-10-02` beta header identify versions by Unix epoch timestamp instead (for example, `1759178010641129`).

### Headers

- `"anthropic-version": optional string`

  The version of the Claude API you want to use.

  Read more about [versioning and our version history](https://platform.claude.com/docs/en/api/versioning?sdk=http).

- `"anthropic-workspace-id": optional string`

  Optional header to select the Workspace for this request. The value is a Workspace ID (for example, `wrkspc_011CZkZaBF1tNoB5wlCeusgy`).

  Only needed for credentials that can act on more than one Workspace. A credential that belongs to a specific Workspace may omit it; if sent, it must match that Workspace.

### Returns

- `DeletedSkillVersion object`

  - `type: "skill_version_deleted"`

    Deleted object type.

    For Skill Versions, this is always `"skill_version_deleted"`.

    default: skill_version_deleted

  - `skill_version_id: string`

    ID of the deleted Skill Version.

  - `id: string`

    **Deprecated**: Use `skill_version_id` instead; `id` always has the same value.

    Unique identifier for this Skill Version. Use it to address the version in
    request paths and to pin the version in references.
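
A minimal sketch of deleting a version and reading `skill_version_id` rather than the deprecated `id`. `delete_skill_version` is a hypothetical helper. It rejects `latest` locally as a precaution, since this endpoint documents only version IDs.

```bash
# Hypothetical helper, not part of the API.
# Usage: delete_skill_version SKILL_ID VERSION_ID
delete_skill_version() {
  local skill_id="$1" version="$2" body

  # Local precaution: "latest" is not documented for this endpoint.
  if [ "$version" = latest ]; then
    echo "pass an explicit version ID" >&2
    return 1
  fi

  body=$(curl -fsS -X DELETE \
    "https://api.anthropic.com/v1/skills/$skill_id/versions/$version" \
    -H 'anthropic-version: 2026-10-21' \
    -H "Authorization: Bearer $ANTHROPIC_API_KEY") || return 1

  # Print the deleted ID; simple text match, a JSON parser is sturdier.
  printf '%s\n' "$body" |
    sed -n 's/.*"skill_version_id"[[:space:]]*:[[:space:]]*"\([^"]*\)".*/\1/p'
}
```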

### Errors

Any method can also return the general [HTTP errors](https://platform.claude.com/docs/en/api/errors?sdk=http).

Each code below is the value of `error.details.error_code` in the response body.

- `claude_code_key_creator_not_member` (HTTP status 400)

  The API key belongs to the Claude Code workspace, and the user who created it is no longer a member of the organization or of that workspace.

- `organization_on_hold` (HTTP status 400)

  Anthropic has disabled the organization for trust and safety reasons. An organization disabled for any other reason, such as billing, does not get this code. `appeal_url`, when present, is where the organization can appeal.

### Example

```bash
curl https://api.anthropic.com/v1/skills/$SKILL_ID/versions/$VERSION \
    -X DELETE \
    -H 'anthropic-version: 2026-10-21' \
    -H "Authorization: Bearer $ANTHROPIC_API_KEY"
```

#### Response (200)

```json
{
  "id": "id",
  "skill_version_id": "skill_version_id",
  "type": "skill_version_deleted"
}
```

### Example (Claude Platform on AWS)

```bash
curl https://aws-external-anthropic.$AWS_REGION.api.aws/v1/skills/$SKILL_ID/versions/$VERSION \
    -X DELETE \
    -H 'anthropic-version: 2026-10-21' \
    --aws-sigv4 "aws:amz:$AWS_REGION:aws-external-anthropic" \
    --user "$AWS_ACCESS_KEY_ID:$AWS_SECRET_ACCESS_KEY" \
    -H "x-amz-security-token: $AWS_SESSION_TOKEN" \
    -H "anthropic-workspace-id: $ANTHROPIC_AWS_WORKSPACE_ID"
```

### Example (Google Cloud, Anthropic managed)

```bash
curl https://claude.googleapis.com/v1/projects/$ANTHROPIC_GOOGLE_CLOUD_PROJECT/locations/global/workspaces/$ANTHROPIC_GOOGLE_CLOUD_WORKSPACE_ID/invoke/v1/skills/$SKILL_ID/versions/$VERSION \
    -X DELETE \
    -H 'anthropic-version: 2026-10-21' \
    -H "Authorization: Bearer $(gcloud auth application-default print-access-token)"
```

### Example (Microsoft Foundry)

```bash
curl https://$ANTHROPIC_FOUNDRY_RESOURCE.services.ai.azure.com/anthropic/v1/skills/$SKILL_ID/versions/$VERSION \
    -X DELETE \
    -H 'anthropic-version: 2026-10-21' \
    -H "api-key: $ANTHROPIC_FOUNDRY_API_KEY"
```

## Domain types

### Deleted Skill Version

- `DeletedSkillVersion object`

  - `type: "skill_version_deleted"`

    Deleted object type.

    For Skill Versions, this is always `"skill_version_deleted"`.

    default: skill_version_deleted

  - `skill_version_id: string`

    ID of the deleted Skill Version.

  - `id: string`

    **Deprecated**: Use `skill_version_id` instead; `id` always has the same value.

    Unique identifier for this Skill Version. Use it to address the version in
    request paths and to pin the version in references.

### Skill Version

- `SkillVersion object`

  - `type: "skill_version"`

    Object type.

    For Skill Versions, this is always `"skill_version"`.

    default: skill_version

  - `id: string`

    Unique identifier for this Skill Version. Use it to address the version in
    request paths and to pin the version in references.

  - `created_at: string`

    ISO 8601 timestamp of when the skill was created.

    format: date-time

  - `description: string`

    Description of the skill version.

    This is extracted from the SKILL.md file in the skill upload.

  - `name: string`

    The Skill's immutable kebab-case slug, set at creation from the `name` in
    the first upload's SKILL.md frontmatter (or from its enclosing directory).
    Every later upload must resolve to the same value. The slug is also the
    top-level directory of the Skill's mounted files and the base name of a
    downloaded archive.

  - `skill_id: string`

    Unique identifier for the skill.

    The format and length of IDs may change over time.